---
title: Guides to common use cases
url: https://platform.claude.com/docs/en/about-claude/use-case-guides/overview
description: "Explore production guides for building common Claude use cases: ticket routing, customer support agents, content moderation, legal summarization, and commerce agents."
---

Claude is designed to handle a wide range of tasks. These in-depth production guides show how to build common use cases with Claude.

<CardGroup cols={2}>
  <Card title="Ticket routing" icon="headset" href="https://platform.claude.com/docs/en/about-claude/use-case-guides/ticket-routing">
    Learn best practices for using Claude to classify and route customer support tickets at scale.
  </Card>

  <Card title="Customer support agent" icon="robot" href="https://platform.claude.com/docs/en/about-claude/use-case-guides/customer-support-chat">
    Use Claude to build context-aware chatbots that improve customer support interactions.
  </Card>

  <Card title="Content moderation" icon="verified" href="https://platform.claude.com/docs/en/about-claude/use-case-guides/content-moderation">
    Learn techniques and best practices for filtering and moderating content with Claude.
  </Card>

  <Card title="Legal summarization" icon="book" href="https://platform.claude.com/docs/en/about-claude/use-case-guides/legal-summarization">
    Summarize legal documents with Claude to extract key information and speed up research.
  </Card>

  <Card title="Commerce agent" icon="building" href="https://platform.claude.com/docs/en/about-claude/use-case-guides/commerce-agents">
    Build shopping and merchant agents from an open-source blueprint that runs on the Messages API, the Claude Agent SDK, and Claude Managed Agents.
  </Card>
</CardGroup>

## Choosing a build path

You can build with Claude along three paths, which differ in how much control you keep and how much of the implementation you offload to Anthropic:

- The [Messages API](https://platform.claude.com/docs/en/build-with-claude/working-with-messages) gives you the most control: you write the agent loop and run your own tools and infrastructure.
- The [Claude Agent SDK](https://code.claude.com/docs/en/agent-sdk/overview) sits in between: it provides the agent loop and tool execution, running in a process you operate.
- [Claude Managed Agents](https://platform.claude.com/docs/en/managed-agents/overview) offloads the most: Anthropic hosts the agent loop, tool execution, and runtime for you.
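
To make "you write the agent loop" concrete, here is a minimal sketch of the kind of loop you own on the Messages API path: call the model, run any tools it requests, send the results back, and repeat until it stops asking for tools. It assumes responses are plain dictionaries modeled on the Messages API tool-use format (`stop_reason`, `tool_use` blocks, and `tool_result` blocks). The names `lookup_order`, `stub_model`, `run_agent`, and `max_turns` are hypothetical, and `stub_model` replaces a real API call with scripted replies so the example runs offline.

```python
import json


def lookup_order(order_id):
    """Hypothetical tool. Real code might query your order database."""
    return {"order_id": order_id, "status": "shipped"}


# You own tool execution: map each tool name to a local function.
TOOLS = {"lookup_order": lookup_order}


def stub_model(messages):
    """Hypothetical stand-in for a Messages API call, with scripted replies."""
    last = messages[-1]["content"]
    if isinstance(last, str):
        # The last message is the user's prompt, so request the tool.
        return {
            "stop_reason": "tool_use",
            "content": [{
                "type": "tool_use",
                "id": "toolu_example",  # placeholder ID
                "name": "lookup_order",
                "input": {"order_id": "A-1"},
            }],
        }
    # The last message holds a tool result, so answer from it.
    order = json.loads(last[0]["content"])
    text = f"Order {order['order_id']} status: {order['status']}"
    return {"stop_reason": "end_turn", "content": [{"type": "text", "text": text}]}


def run_agent(prompt, call_model, max_turns=5):
    """Hypothetical agent loop. max_turns is an assumed safety cap."""
    messages = [{"role": "user", "content": prompt}]
    for _ in range(max_turns):
        response = call_model(messages)
        messages.append({"role": "assistant", "content": response["content"]})

        if response["stop_reason"] != "tool_use":
            # No tools requested: join the text blocks into the final answer.
            return "".join(
                block["text"]
                for block in response["content"]
                if block["type"] == "text"
            )

        # Run each requested tool and pair its output with the request ID.
        results = [
            {
                "type": "tool_result",
                "tool_use_id": block["id"],
                "content": json.dumps(TOOLS[block["name"]](**block["input"])),
            }
            for block in response["content"]
            if block["type"] == "tool_use"
        ]
        messages.append({"role": "user", "content": results})

    raise RuntimeError("Agent did not finish within max_turns")


answer = run_agent("Where is order A-1?", stub_model)
print(answer)  # Order A-1 status: shipped
```

The loop in `run_agent` and the dispatch through `TOOLS` roughly correspond to the pieces that the Claude Agent SDK provides and that Claude Managed Agents hosts. A production loop would likely also send tool definitions with each request, handle tool errors, and treat other stop reasons (such as hitting the token limit) separately.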