---
title: Commerce agent
url: https://platform.claude.com/docs/en/about-claude/use-case-guides/commerce-agents
description: Build a shopping agent and a merchant agent on Claude using Claude for commerce, an open-source blueprint with working implementations on the Messages API, the Claude Agent SDK, and Claude Managed Agents.
---

This guide shows how to build two commerce agents on Claude: a shopping agent that customers use inside your app, and a merchant agent for the people running the store, whether they are the business’s own operations staff or the sellers on its platform. Both agents come from Claude for commerce, an open-source blueprint that includes the following:

* A working implementation of each agent on the [Messages API](https://platform.claude.com/docs/en/build-with-claude/working-with-messages), the [Claude Agent SDK](https://code.claude.com/docs/en/agent-sdk/overview), and [Claude Managed Agents](https://platform.claude.com/docs/en/managed-agents/overview)
* Runnable examples for retail, travel, telecom, and entertainment
* A Claude Code plugin that scaffolds the same design against your own systems

The code, setup instructions, and safety documentation are in the [Claude for commerce repository on GitHub](https://github.com/anthropics/commerce-agents). For how the agents are built and why, including the single-agent-with-skills design, UI components as tools, harness-enforced safety, prompt caching, memory, and evals, read the engineering post [A guide to the anatomy of effective commerce agents](https://claude.com/blog/the-anatomy-of-effective-commerce-agents).

<Note>
  The blueprint is a reference implementation to fork and adapt, not a supported product or hosted service.
</Note>

## The shopping agent

The shopping agent runs inside your app and reaches your systems through a single backend interface that you implement over your catalog, cart, preferences, order, policy, and fulfillment services. No method on that interface places an order or moves money. In a conversation, the agent can:

* Search the catalog, compare finalists, and turn a described need into a shortlist and a recommendation.
* Plan a coordinated set of items toward a goal such as a trip, an event, or a room, and fit it to a budget.
* Show products, comparisons, plans, order status, and the cart as UI components rendered in the conversation.
* Fill the cart and hand off to your checkout.
* Answer order, delivery, return, and policy questions from your own order and policy systems.
* Remember what a customer asks it to remember and apply it in later sessions.
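
The following minimal sketch shows the shape such a backend interface could take: the agent can search, fill the cart, and stage a checkout summary, but has no method to call that would place an order. Every class, method, and field name here is hypothetical and is not taken from the blueprint.

```python
from dataclasses import dataclass, field
from typing import Protocol


@dataclass(frozen=True)
class Product:
    id: str
    name: str
    price_cents: int


class ShoppingBackend(Protocol):
    """Hypothetical subset of a backend interface. It has no order or payment method."""

    def search_catalog(self, query: str) -> list[Product]: ...
    def add_to_cart(self, product_id: str, quantity: int) -> None: ...
    def stage_checkout(self) -> dict: ...


@dataclass
class InMemoryBackend:
    """Stand-in for real catalog and cart services (illustration only)."""

    catalog: dict[str, Product]
    cart: dict[str, int] = field(default_factory=dict)

    def search_catalog(self, query: str) -> list[Product]:
        # Case-insensitive substring match stands in for a real search service.
        needle = query.lower()
        return [p for p in self.catalog.values() if needle in p.name.lower()]

    def add_to_cart(self, product_id: str, quantity: int) -> None:
        if product_id not in self.catalog:
            raise KeyError(f"unknown product: {product_id}")
        self.cart[product_id] = self.cart.get(product_id, 0) + quantity

    def stage_checkout(self) -> dict:
        # Returns a summary for the customer to confirm; nothing is charged.
        total = sum(self.catalog[pid].price_cents * qty for pid, qty in self.cart.items())
        return {"lines": dict(self.cart), "total_cents": total, "status": "awaiting_customer"}


backend: ShoppingBackend = InMemoryBackend({"p1": Product("p1", "Trail shoe", 8900)})
backend.add_to_cart(backend.search_catalog("shoe")[0].id, 2)
summary = backend.stage_checkout()
```

Leaving the order method out of the interface enforces the limit in code, so it holds regardless of what the model is asked to do.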

Five skills load on demand to cover search and discovery, purchase research, planning toward a goal, customer care, and memory and personalization. Rules the agent needs on most turns, such as grounding, cart and checkout semantics, and presentation, live in the system prompt instead.
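
One way to implement this split is to keep the frequently needed rules and a one-line index of skills in the system prompt, and to return a skill's full text only when the model asks for it. In this sketch, the `load_skill` tool, the skill IDs, and all instruction text are assumptions for illustration, and only two of the five skills are shown.

```python
# Hypothetical rules needed on most turns; these always ship in the system prompt.
ALWAYS_ON_RULES = [
    "State prices and availability only from tool results.",
    "Stage checkout for the customer to confirm.",
]

# Hypothetical skills: name -> (one-line summary, full instructions).
SKILLS = {
    "customer-care": (
        "Order, delivery, return, and policy questions.",
        "Look up the order first, then quote the matching policy text.",
    ),
    "purchase-research": (
        "Compare finalists and recommend one.",
        "Fetch details for each finalist before comparing them.",
    ),
}


def build_system_prompt() -> str:
    """Combine the always-on rules with a short skill index (summaries only)."""
    index = [f"- {name}: {summary}" for name, (summary, _) in sorted(SKILLS.items())]
    return "\n".join([*ALWAYS_ON_RULES, "Skills (call load_skill to read one):", *index])


def load_skill(name: str) -> str:
    """Hypothetical tool handler: return the full instructions for one skill."""
    if name not in SKILLS:
        return f"Unknown skill. Available: {', '.join(sorted(SKILLS))}"
    return SKILLS[name][1]
```

With this layout the system prompt stays identical from turn to turn, and a skill's text enters the conversation only when it is relevant.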

The agent states products, prices, availability, and store terms only from tool results in the conversation, and cart writes accept only product IDs that a catalog or order tool returned in that session. Checkout stages a summary that the customer confirms in your app. If you use a hosted checkout, your backend returns the checkout URL and the host app renders it without passing it through the model.
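
Both rules can be enforced in the code that runs the tools rather than in the prompt. This sketch tracks which product IDs a session has seen and sends the checkout URL to the host on a separate channel. The `Session` class, its methods, the event format, and the URL are hypothetical.

```python
from typing import Callable


class Session:
    """Hypothetical per-conversation state held outside the model."""

    def __init__(self) -> None:
        self.seen_ids: set[str] = set()
        self.cart: dict[str, int] = {}
        self.host_events: list[dict] = []  # rendered by the host, never sent to the model

    def record_tool_result(self, product_ids: list[str]) -> None:
        # Called after every catalog or order tool returns.
        self.seen_ids.update(product_ids)

    def add_to_cart(self, product_id: str, quantity: int = 1) -> dict:
        # Reject any ID that no tool returned in this session.
        if product_id not in self.seen_ids:
            return {"ok": False, "error": "product ID was not returned by a tool"}
        self.cart[product_id] = self.cart.get(product_id, 0) + quantity
        return {"ok": True}

    def checkout(self, create_hosted_checkout: Callable[[dict], str]) -> dict:
        # The URL goes to the host channel; the model receives only a status.
        url = create_hosted_checkout(self.cart)
        self.host_events.append({"type": "checkout_link", "url": url})
        return {"status": "staged", "items": sum(self.cart.values())}


session = Session()
session.record_tool_result(["p1", "p2"])
accepted = session.add_to_cart("p1")
rejected = session.add_to_cart("p9")  # never returned by a tool
# Placeholder URL standing in for your checkout provider.
model_view = session.checkout(lambda cart: "https://checkout.example.com/abc")
```

Because the model never receives the URL, it cannot alter it or repeat it incorrectly.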

## The merchant agent

The merchant agent supports the people running the store. It reaches your analytics, catalog, inventory, pricing, and campaign systems through its own backend interface, and it can:

* Explain how the business is doing: why a metric moved, which segment drove it, and pace against a comparable period. An optional analysis delegate runs read-only queries under a time and size budget.
* Present a daily digest of what needs attention, including low stock, slow movers, and order exceptions.
* Improve listing content and fix catalog data from material the operator supplies.
* Recommend price changes and promotions within the store’s guardrails, with a margin preview.
* Draft marketing campaigns with audiences, placements, and budget.
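
To make the analysis delegate's limits concrete, here is one way to run read-only queries under a time and size budget. The sketch assumes SQLite in place of your analytics store, and the function names, table, and budget values are illustrative rather than the blueprint's.

```python
import sqlite3
import time

# Only these SQLite actions are authorized; writes, DDL, and PRAGMA are denied.
READ_ACTIONS = {sqlite3.SQLITE_SELECT, sqlite3.SQLITE_READ, sqlite3.SQLITE_FUNCTION}


def make_read_only(conn: sqlite3.Connection) -> None:
    """Deny every non-read statement on this dedicated connection."""

    def authorize(action, arg1, arg2, db_name, source):
        return sqlite3.SQLITE_OK if action in READ_ACTIONS else sqlite3.SQLITE_DENY

    conn.set_authorizer(authorize)


def run_budgeted(conn, sql, max_seconds=2.0, max_rows=100):
    """Run one query under assumed budgets; return (rows, truncated)."""
    deadline = time.monotonic() + max_seconds
    # A truthy return value aborts the query with sqlite3.OperationalError.
    conn.set_progress_handler(lambda: time.monotonic() > deadline, 1000)
    try:
        # Fetch one extra row to detect whether the result was cut off.
        rows = conn.execute(sql).fetchmany(max_rows + 1)
    finally:
        conn.set_progress_handler(None, 0)
    return rows[:max_rows], len(rows) > max_rows


conn = sqlite3.connect(":memory:")
conn.execute("CREATE TABLE sales (segment TEXT, revenue INTEGER)")  # fictional data
conn.executemany("INSERT INTO sales VALUES (?, ?)", [("new", 10), ("repeat", 30)] * 150)
conn.commit()
make_read_only(conn)

rows, truncated = run_budgeted(
    conn, "SELECT segment, SUM(revenue) FROM sales GROUP BY segment ORDER BY segment"
)
```

Returning the `truncated` flag lets the agent say that it saw a partial result instead of treating it as complete.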

Its five skills cover performance insights, inventory and operations, catalog and listings, pricing and promotions, and marketing campaigns.

Every write the merchant agent proposes, whether a listing update, a price change, an inventory action, a promotion, or a campaign, is a staged change with a server-generated ID that the operator sees as a preview card. Guardrails such as maximum price move, promotion depth, restock size, campaign budget, and protected fields are checked when the change is staged and again when it is applied. The change applies only after a person approves it outside the conversation, through a mechanism that depends on the path:

* Messages API: a button in the merchant portal
* Agent SDK: a confirmation prompt in the console
* Claude Managed Agents: an [always-ask permission policy](https://platform.claude.com/docs/en/managed-agents/permission-policies) on the apply tool

An approval typed in chat approves nothing.
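
The stage, approve, and apply sequence can be sketched for a single price guardrail as follows. The `ChangeStore` class, its method names, and the 10 percent limit are assumptions for illustration, not values from the blueprint.

```python
import uuid

MAX_PRICE_MOVE_PERCENT = 10  # assumed guardrail value


class GuardrailError(Exception):
    pass


class ChangeStore:
    """Hypothetical server-side store of staged price changes."""

    def __init__(self, prices: dict[str, int]) -> None:
        self.prices = prices  # SKU -> live price in cents
        self.staged: dict[str, tuple[str, int]] = {}
        self.approved: set[str] = set()

    def _check(self, sku: str, new_price: int) -> None:
        # Compare against the live price, using integers to avoid rounding drift.
        current = self.prices[sku]
        if abs(new_price - current) * 100 > MAX_PRICE_MOVE_PERCENT * current:
            raise GuardrailError(f"price move on {sku} exceeds the limit")

    def stage(self, sku: str, new_price: int) -> dict:
        """Agent tool: check guardrails and return data for a preview card."""
        self._check(sku, new_price)
        change_id = uuid.uuid4().hex  # generated by the server, not the model
        self.staged[change_id] = (sku, new_price)
        return {"id": change_id, "sku": sku, "from": self.prices[sku], "to": new_price}

    def approve(self, change_id: str) -> None:
        """Host-only action (for example, a portal button). Never exposed as a tool."""
        if change_id not in self.staged:
            raise KeyError(change_id)
        self.approved.add(change_id)

    def apply(self, change_id: str) -> None:
        """Write the change only if it is approved and still within guardrails."""
        if change_id not in self.approved:
            raise PermissionError("change has no out-of-conversation approval")
        sku, new_price = self.staged[change_id]
        self._check(sku, new_price)  # second check, at apply time
        self.prices[sku] = new_price
        del self.staged[change_id]
        self.approved.discard(change_id)


store = ChangeStore({"sku-1": 1000})
card = store.stage("sku-1", 1080)
store.approve(card["id"])
store.apply(card["id"])
```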

## Vertical examples

Each example includes a customer storefront and a merchant portal, both running on fictional data.

| Vertical | Storefront | Merchant portal |
| ----- | ----- | ----- |
| Retail | Search, comparison, plans, cart, checkout, and memory over the built-in components | Daily digest, staged restocks and listing fixes, and the analysis delegate over a SQL view |
| Travel | Date-bound inventory and an itinerary component | Occupancy calendar and date-window rate moves |
| Telecom | Account context, a plan matrix, and server-authored fee disclosures | Plan mix, price moves that state the lines affected, and protected regulated fees |
| Entertainment | Timed holds, waitlists, transfers, a venue map, and all-in fee disclosures | Event pacing, hold releases that add real capacity, and fee-preserving price moves |
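
As a worked example of the fee handling in the telecom and entertainment rows, this sketch assumes that a fee-preserving price move changes only the base price, and that the server composes the all-in disclosure text. The function names, fee labels, amounts, and wording are hypothetical.

```python
def move_price(offer: dict, percent: int) -> dict:
    """Assumed semantics: scale the base price and copy the fees unchanged."""
    new_base = offer["base_cents"] * (100 + percent) // 100  # rounds down to a whole cent
    return {"base_cents": new_base, "fees_cents": dict(offer["fees_cents"])}


def dollars(cents: int) -> str:
    return f"${cents // 100}.{cents % 100:02d}"


def all_in_disclosure(offer: dict) -> str:
    """Build the disclosure on the server so the model does not compute the total."""
    fees = offer["fees_cents"]
    total = offer["base_cents"] + sum(fees.values())
    itemized = ", ".join(f"{name} {dollars(cents)}" for name, cents in fees.items())
    return f"{dollars(total)} all-in (base {dollars(offer['base_cents'])}, {itemized})"


# Fictional ticket with two fees.
ticket = {"base_cents": 8000, "fees_cents": {"service": 1200, "venue": 300}}
repriced = move_price(ticket, 10)
print(all_in_disclosure(repriced))
# $103.00 all-in (base $88.00, service $12.00, venue $3.00)
```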

## Where it runs

The Messages API and Agent SDK paths run against the Claude API, [Amazon Bedrock](https://platform.claude.com/docs/en/build-with-claude/claude-in-amazon-bedrock), [Claude Models on Google Cloud (Google managed)](https://platform.claude.com/docs/en/build-with-claude/claude-models-on-google-cloud/google-managed), or [Microsoft Foundry](https://platform.claude.com/docs/en/build-with-claude/claude-in-microsoft-foundry). They can also run through your own gateway. The Claude Managed Agents path runs on the Claude API. The repository’s deployment guide shows where each path selects its platform and which model ID format each expects.
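
If you make the path and platform configurable, a startup check can reject a combination that is not listed above. This sketch encodes those combinations; the string keys and the `check_deployment` helper are hypothetical and are not configuration values from the repository.

```python
# Hypothetical keys; use the names from the repository's deployment guide instead.
ALL_PLATFORMS = {
    "claude-api",
    "amazon-bedrock",
    "google-cloud",
    "microsoft-foundry",
    "custom-gateway",
}

PLATFORMS_BY_PATH = {
    "messages-api": ALL_PLATFORMS,
    "agent-sdk": ALL_PLATFORMS,
    "managed-agents": {"claude-api"},
}


def check_deployment(path: str, platform: str) -> None:
    """Raise ValueError if the path is unknown or does not list the platform."""
    if path not in PLATFORMS_BY_PATH:
        raise ValueError(f"unknown path: {path}")
    allowed = PLATFORMS_BY_PATH[path]
    if platform not in allowed:
        raise ValueError(f"{path} runs on: {', '.join(sorted(allowed))}")


check_deployment("agent-sdk", "amazon-bedrock")  # passes silently
```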

## Build your own with the Claude Code plugin

The blueprint ships with a [Claude Code](https://code.claude.com/docs/en/overview) plugin that reads the cloned repository as its reference and builds an agent against your own systems. Its four commands cover the path from nothing to a tested agent:

| Command | What it does |
| ----- | ----- |
| `/scaffold-commerce-agent` | Interviews you about your stack, plays the plan back, and scaffolds a shopping agent, a merchant agent, or both on the reference packages |
| `/add-commerce-flow` | Adds one flow to an existing agent by copying its skill, wiring the tools it calls, and writing its first eval cases |
| `/author-commerce-evals` | Builds an eval suite with a runner, the first cases against your own catalog, and a replay gate for CI |
| `/review-commerce-agent` | Maps an agent you already run, compares it with the reference, and converts the parts you pick |

The plugin also includes six skills, covering the architecture, prompt caching, UI as tools, trust and safety, evals, and merchant operations. Each skill loads whenever a Claude Code conversation matches its topic. Installation instructions are in the repository README.

To adapt the reference by hand instead:

* Implement the shopping or merchant backend interface over your services.
* Use the configuration flags to switch off the systems you don’t have, so their tools and prompt lines drop out.
* Set your brand name, assistant name, and voice.

The repository’s backend guide walks through identity and credentials, ordered flows, checkout hand-off, and products with options. A pilot can implement search and product details and stub the rest.
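
The effect of the configuration flags can be sketched by registering each system's tools together with its prompt line, so that one flag removes both. The flag names, prompt text, brand, and assistant name here are hypothetical; the repository defines the real ones.

```python
from dataclasses import dataclass


@dataclass(frozen=True)
class System:
    tools: tuple[str, ...]
    prompt_line: str


# Hypothetical registry: each system owns its tools and its prompt line.
SYSTEMS = {
    "catalog": System(("search_products", "get_product_details"), "Search before recommending."),
    "cart": System(("add_to_cart",), "Add only product IDs returned by a tool."),
    "orders": System(("get_order_status",), "Look up the order before answering."),
}


def assemble(flags: dict[str, bool], brand: str, assistant: str) -> tuple[list[str], str]:
    """Return the tool names and system prompt for the enabled systems only."""
    # A system missing from the flags counts as disabled.
    enabled = [system for name, system in SYSTEMS.items() if flags.get(name, False)]
    tools = [tool for system in enabled for tool in system.tools]
    lines = [f"You are {assistant}, the assistant for {brand}."]
    lines += [system.prompt_line for system in enabled]
    return tools, "\n".join(lines)


# A pilot with only search and product details switched on.
tools, prompt = assemble({"catalog": True}, brand="Example Outfitters", assistant="Scout")
```

Removing the prompt line along with the tools keeps the model from being told about a capability it cannot call.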

## Get started

<CardGroup cols={2}>
  <Card title="Claude for commerce on GitHub" icon="github-logo" href="https://github.com/anthropics/commerce-agents">
    Clone the blueprint and run both agents locally.
  </Card>

  <Card title="A guide to the anatomy of effective commerce agents" icon="book" href="https://claude.com/blog/the-anatomy-of-effective-commerce-agents">
    Read how the agents are built and why.
  </Card>
</CardGroup>