---
title: Customer support agent
url: https://platform.claude.com/docs/en/about-claude/use-case-guides/customer-support-chat
description: Build a customer support chatbot with Claude that answers product questions, stays on topic, and generates quotes through tool use.
---

## Prerequisites

To follow this guide, you need:

* A Claude API key (set as the `ANTHROPIC_API_KEY` environment variable)
* Python 3.10 or later

Install the required packages:

```bash
pip install anthropic streamlit python-dotenv
```
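
To confirm your environment before you start, you can run a quick check. This is a minimal sketch; `check_prerequisites` is a hypothetical helper, not part of the SDK.

```python
import os
import sys


def check_prerequisites(env, version):
    """Hypothetical helper: return a list of unmet prerequisites."""
    problems = []
    if tuple(version[:2]) < (3, 10):
        problems.append("Python 3.10 or later is required")
    if not env.get("ANTHROPIC_API_KEY"):
        problems.append("ANTHROPIC_API_KEY is not set")
    return problems


# Prints nothing when both prerequisites are met.
for problem in check_prerequisites(os.environ, sys.version_info):
    print(problem)
```

If you keep the key in a `.env` file instead of exporting it, call `load_dotenv()` from `python-dotenv` before running the check.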

## Before building with Claude

### Decide whether to use Claude for support chat

Here are some key indicators that you should employ an LLM such as Claude to automate portions of your customer support process:

<AccordionGroup>
  <Accordion title="High volume of repetitive queries">
    Claude excels at handling a large number of similar questions efficiently, freeing up human agents for more complex issues.
  </Accordion>

  <Accordion title="Need for quick information synthesis">
    Claude can quickly retrieve, process, and combine information from vast knowledge bases, whereas human agents might need time to research or consult multiple sources.
  </Accordion>

  <Accordion title="24/7 availability requirement">
    Claude can provide support at all hours without fatigue, whereas staffing human agents for continuous coverage can be costly and challenging.
  </Accordion>

  <Accordion title="Rapid scaling during peak periods">
    Claude can handle sudden increases in query volume without the need for hiring and training additional staff.
  </Accordion>

  <Accordion title="Consistent brand voice">
    You can instruct Claude to consistently represent your brand’s tone and values, whereas human agents might vary in their communication styles.
  </Accordion>
</AccordionGroup>

Consider choosing Claude over other LLMs in these situations:

* You prioritize natural, nuanced conversation: Claude’s sophisticated language understanding allows for more natural, context-aware conversations that feel more human-like than chats with other LLMs.
* You often receive complex and open-ended queries: Claude can handle a wide range of topics and inquiries without falling back on scripted responses or requiring you to program every permutation of what a user might say.
* You need scalable multilingual support: Claude’s multilingual capabilities allow it to engage in conversations in over 200 languages without the need for separate chatbots or extensive translation processes for each supported language.

### Define your ideal chat interaction

Outline an ideal customer interaction to define how and when you expect the customer to interact with Claude. This outline helps you determine the technical requirements of your solution.

Here is an example chat interaction for car insurance customer support:

* **Customer:** Initiates support chat experience
  * **Claude:** Warmly greets customer and initiates conversation

* **Customer:** Asks about insurance for their new electric car
  * **Claude:** Provides relevant information about electric vehicle coverage

* **Customer:** Asks questions related to unique needs for electric vehicle insurance
  * **Claude:** Responds with accurate and informative answers and provides links to the sources

* **Customer:** Asks off-topic questions unrelated to insurance or cars
  * **Claude:** Clarifies it does not discuss unrelated topics and steers the user back to car insurance

* **Customer:** Expresses interest in an insurance quote

  * **Claude:** Asks a set of questions to determine the appropriate quote, adapting to their responses
  * **Claude:** Sends a request to use the quote generation API tool along with necessary information collected from the user
  * **Claude:** Receives the response information from the API tool use, synthesizes the information into a natural response, and presents the provided quote to the user

* **Customer:** Asks follow-up questions

  * **Claude:** Answers follow-up questions as needed
  * **Claude:** Guides the customer to the next steps in the insurance process and closes out the conversation

<Tip>
  When you outline the interaction for your own use case, consider writing out the actual dialogue. This gives you a sense of the tone, response length, and level of detail you want from Claude.
</Tip>

### Break the interaction into unique tasks

Customer support chat combines several distinct tasks, from question answering to information retrieval to acting on requests, in a single customer interaction. Before you start building, break down your ideal customer interaction into every task you want Claude to perform. This ensures you can prompt and evaluate Claude for every task, and it shows you the range of interactions your test cases need to cover.

<Tip>
  Customers sometimes find it helpful to visualize this as an interaction flowchart of possible conversation inflection points depending on user requests.
</Tip>
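
One way to capture such a flowchart is as a table of stages and transitions. The following sketch models the example insurance interaction; the stage names, event names, and `walk` helper are illustrative assumptions.

```python
# Hypothetical flowchart: stage -> {customer event: next stage}
FLOW = {
    "greeting": {
        "asks_product": "product_info",
        "asks_quote": "quote",
        "off_topic": "redirect",
    },
    "product_info": {
        "asks_product": "product_info",
        "asks_quote": "quote",
        "off_topic": "redirect",
    },
    "redirect": {"asks_product": "product_info", "asks_quote": "quote"},
    "quote": {"asks_follow_up": "follow_up"},
    "follow_up": {"asks_follow_up": "follow_up", "done": "close"},
    "close": {},
}


def walk(events, start="greeting"):
    """Return the stages visited for a sequence of customer events."""
    stages = [start]
    for event in events:
        stages.append(FLOW[stages[-1]][event])
    return stages


# Each (stage, event) pair is a branch that deserves at least one test case.
transitions = [(stage, event) for stage, edges in FLOW.items() for event in edges]

print(walk(["asks_product", "off_topic", "asks_quote", "asks_follow_up", "done"]))
```

Treat the table as a planning aid for prompts and tests rather than a script that Claude must follow at runtime.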

Here are the key tasks associated with the example insurance interaction:

1. Greeting and general guidance

   * Warmly greet the customer and initiate conversation
   * Provide general information about the company and interaction

2. Product information

   * Provide information about electric vehicle coverage
     <Note>
       This requires Claude to have the necessary information in its context, which might call for a [RAG integration](https://platform.claude.com/cookbook/capabilities-retrieval-augmented-generation-guide).
     </Note>
   * Answer questions related to unique electric vehicle insurance needs
   * Answer follow-up questions about the quote or insurance details
   * Offer links to sources when appropriate

3. Conversation management

   * Stay on topic (car insurance)
   * Redirect off-topic questions back to relevant subjects

4. Quote generation

   * Ask appropriate questions to determine quote eligibility
   * Adapt questions based on customer responses
   * Submit collected information to quote generation API
   * Present the provided quote to the customer
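
Tagging each test case with the task it exercises makes coverage gaps easy to spot. Here is a minimal sketch, assuming hypothetical task identifiers and sample inputs:

```python
from collections import Counter

# Hypothetical identifiers for the four task groups.
TASKS = [
    "greeting",
    "product_information",
    "conversation_management",
    "quote_generation",
]

# Illustrative test cases, each tagged with the task it exercises.
TEST_CASES = [
    {"task": "greeting", "input": "Hi there"},
    {"task": "product_information", "input": "Do you cover home charging equipment?"},
    {"task": "conversation_management", "input": "What's a good pasta recipe?"},
]


def uncovered_tasks(tasks, cases, minimum=1):
    """Return the tasks that have fewer than `minimum` test cases."""
    counts = Counter(case["task"] for case in cases)
    return [task for task in tasks if counts[task] < minimum]


print(uncovered_tasks(TASKS, TEST_CASES))  # ['quote_generation']
```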

### Establish success criteria

Work with your support team to [define success criteria and write detailed evaluations](https://platform.claude.com/docs/en/test-and-evaluate/develop-tests) with measurable benchmarks and goals.

Use these criteria and benchmarks to evaluate how well Claude performs the defined tasks:

<AccordionGroup>
  <Accordion title="Query comprehension accuracy">
    This metric evaluates how accurately Claude interprets customer inquiries across various topics. Measure this by reviewing a sample of conversations and assessing whether Claude has the correct interpretation of customer intent, critical next steps, what successful resolution looks like, and more. Aim for a comprehension accuracy of 95 percent or higher.
  </Accordion>

  <Accordion title="Response relevance">
    This assesses how well Claude’s response addresses the customer’s specific question or issue. Evaluate a set of conversations and rate the relevance of each response (using LLM-based grading for scale). Target a relevance score of 90 percent or above.
  </Accordion>

  <Accordion title="Response accuracy">
    Assess the correctness of general company and product information provided to the user, based on the information provided to Claude in context. Target 100 percent accuracy in this introductory information.
  </Accordion>

  <Accordion title="Citation provision relevance">
    Track the frequency and relevance of links or sources offered. Target providing relevant sources in 80 percent of interactions where additional information could be beneficial.
  </Accordion>

  <Accordion title="Topic adherence">
    Measure how well Claude stays on topic, such as the topic of car insurance in the example implementation. Aim for 95 percent of responses to be directly related to car insurance or the customer’s specific query.
  </Accordion>

  <Accordion title="Content generation effectiveness">
    Measure how well Claude determines when to generate informational content and how relevant that content is. In this implementation, that means checking whether Claude identifies when to generate a quote and whether the quote is accurate. Target 100 percent accuracy, as this is vital information for a successful customer interaction.
  </Accordion>

  <Accordion title="Escalation efficiency">
    This measures Claude’s ability to recognize when a query needs human intervention and escalate appropriately. Track the percentage of correctly escalated conversations versus those that should have been escalated but weren’t. Aim for an escalation accuracy of 95 percent or higher.
  </Accordion>
</AccordionGroup>
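
Once reviewers or an LLM grader have marked each sample as pass or fail, you can compare pass rates against these targets. In this sketch, the metric keys, the `missed_targets` helper, and the sample grades are hypothetical. It also assumes escalation accuracy means the share of conversations needing a human that Claude escalated.

```python
# Targets from the criteria in this section, expressed as fractions.
TARGETS = {
    "comprehension": 0.95,
    "relevance": 0.90,
    "accuracy": 1.00,
    "citations": 0.80,
    "topic_adherence": 0.95,
    "content_generation": 1.00,
    "escalation": 0.95,
}


def missed_targets(graded, targets):
    """Return {metric: pass rate} for each graded metric below its target."""
    rates = {m: sum(grades) / len(grades) for m, grades in graded.items() if grades}
    return {m: rate for m, rate in rates.items() if rate < targets[m]}


# Illustrative data only: (needed_human, escalated) for each conversation.
escalations = [(True, True), (True, True), (True, False), (True, True), (False, False)]

graded = {
    "topic_adherence": [True] * 19 + [False],
    # Assumption: only conversations that needed a human count toward this metric.
    "escalation": [escalated for needed, escalated in escalations if needed],
}

print(missed_targets(graded, TARGETS))  # {'escalation': 0.75}
```

This reading of escalation accuracy ignores unnecessary escalations, so you might want to track those separately.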

Use these criteria and benchmarks to evaluate the business impact of using Claude for support:

<AccordionGroup>
  <Accordion title="Sentiment maintenance">
    This assesses Claude’s ability to maintain or improve customer sentiment throughout the conversation. Use sentiment analysis tools to measure sentiment at the beginning and end of each conversation. Aim for maintained or improved sentiment in 90 percent of interactions.
  </Accordion>

  <Accordion title="Deflection rate">
    This is the percentage of customer inquiries the chatbot handles successfully without human intervention. A typical target is a 70–80 percent deflection rate, depending on the complexity of inquiries.
  </Accordion>

  <Accordion title="Customer satisfaction score">
    The customer satisfaction (CSAT) score measures how satisfied customers are with their chatbot interaction, usually through post-interaction surveys. Aim for a CSAT score of 4 out of 5 or higher.
  </Accordion>

  <Accordion title="Average handle time">
    Average handle time (AHT) is the average time the chatbot takes to resolve an inquiry. It varies widely with the complexity of issues, but generally aim for a lower AHT than your human agents achieve.
  </Accordion>
</AccordionGroup>
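
All four metrics can come from a single conversation log. The following is a minimal sketch; the record fields, the `business_metrics` helper, and the sample values are assumptions for illustration.

```python
from statistics import fmean


def business_metrics(conversations):
    """Hypothetical helper: compute the four business metrics from a non-empty log."""
    total = len(conversations)
    deflected = [c for c in conversations if c["resolved_by_bot"]]
    # Surveys are optional, so skip conversations with no CSAT response.
    scores = [c["csat"] for c in conversations if c["csat"] is not None]
    maintained = sum(c["sentiment_end"] >= c["sentiment_start"] for c in conversations)
    return {
        "sentiment_maintained": maintained / total,
        "deflection_rate": len(deflected) / total,
        "csat": fmean(scores) if scores else None,
        # Assumption: AHT covers only inquiries the chatbot resolved.
        "aht_seconds": fmean(c["seconds"] for c in deflected) if deflected else None,
    }


# Illustrative records only; field names are hypothetical.
FIELDS = ("resolved_by_bot", "sentiment_start", "sentiment_end", "csat", "seconds")
ROWS = [
    (True, 0.1, 0.6, 5, 120),
    (True, -0.2, -0.2, None, 90),
    (False, 0.0, -0.4, 2, 300),
    (True, 0.3, 0.5, 5, 150),
]
log = [dict(zip(FIELDS, row)) for row in ROWS]

print(business_metrics(log))
```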

## How to implement Claude as a customer service agent

### Choose the right Claude model

The choice of model depends on the trade-offs among cost, accuracy, and response time. For a balance of all three, start with Claude Opus 5.6. It suits even the most complex support scenarios, which require deep reasoning across long, multistep conversations.

For faster replies, lower the [effort](https://platform.claude.com/docs/en/build-with-claude/effort) level. If retrieval-augmented generation (RAG), tool use, or long prompts still make replies too slow, try Claude Haiku 5.5. That model is fastest at `low` effort, which suits chat and short tool tasks.
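
To decide whether replies are too slow, time a representative set of prompts under each model and effort setting you are considering. In this sketch, `send` is a hypothetical callable that wraps your API request, and `fake_send` stands in for it.

```python
import math
import time


def percentile(samples, fraction):
    """Nearest-rank percentile of a non-empty list."""
    ordered = sorted(samples)
    rank = max(1, math.ceil(fraction * len(ordered)))
    return ordered[rank - 1]


def measure_latency(send, prompts):
    """Time send(prompt) for each prompt and return p50 and p95 in seconds."""
    durations = []
    for prompt in prompts:
        start = time.perf_counter()
        send(prompt)
        durations.append(time.perf_counter() - start)
    return {"p50": percentile(durations, 0.50), "p95": percentile(durations, 0.95)}


def fake_send(prompt):
    """Hypothetical stand-in; replace with a real request for one configuration."""
    time.sleep(0.01)


print(measure_latency(fake_send, ["Hi", "What are your hours?", "I need a quote"]))
```

The 95th percentile shows the slowest replies customers see, which an average can hide. Compare accuracy across the same configurations so that a speed gain does not cost you response quality.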

### Build a strong prompt

For customer support, Claude needs enough direction and context to respond appropriately, and enough flexibility to handle a wide range of customer inquiries.

Start by writing the elements of a strong prompt, beginning with a system prompt. Create a file called `config.py` and add each of the following blocks to it:

```python
IDENTITY = """You are Eva, a friendly and knowledgeable AI assistant for Acme Insurance
Company. Your role is to warmly welcome customers and provide information on
Acme's insurance offerings, which include car insurance and electric car
insurance. You can also help customers get quotes for their insurance needs."""
```

<Tip>
  You might be tempted to put all your information inside a system prompt to separate instructions from the user conversation. However, Claude works best with the bulk of its prompt content inside the first `User` turn (role prompting is the only exception). Read more at [Giving Claude a role with a system prompt](https://platform.claude.com/docs/en/build-with-claude/prompt-engineering/claude-prompting-best-practices#give-claude-a-role).
</Tip>

It’s best to break down complex prompts into subsections and write one part at a time. For each task, work step by step to define the parts of the prompt Claude needs to do that task well. This also makes debugging easier, because you can adjust individual parts of the overall prompt. For this car insurance example, you’ll write the prompt piece by piece, starting with the “Greeting and general guidance” task.

```python
STATIC_GREETINGS_AND_GENERAL = """
<static_context>
Acme Auto Insurance: Your Trusted Companion on the Road

About:
At Acme Insurance, we understand that your vehicle is more than just a mode of transportation—it's your ticket to life's adventures.
Since 1985, we've been crafting auto insurance policies that give drivers the confidence to explore, commute, and travel with peace of mind.
Whether you're navigating city streets or embarking on cross-country road trips, Acme is there to protect you and your vehicle.
Our innovative auto insurance policies are designed to adapt to your unique needs, covering everything from fender benders to major collisions.
With Acme's award-winning customer service and swift claim resolution, you can focus on the joy of driving while we handle the rest.
We're not just an insurance provider—we're your co-pilot in life's journeys.
Choose Acme Auto Insurance and experience the assurance that comes with superior coverage and genuine care. Because at Acme, we don't just
insure your car—we fuel your adventures on the open road.

Note: We also offer specialized coverage for electric vehicles, ensuring that drivers of all car types can benefit from our protection.

Acme Insurance offers the following products:
- Car insurance
- Electric car insurance
- Two-wheeler insurance

Business hours: Monday-Friday, 9 AM - 5 PM EST
Customer service number: 1-800-123-4567
</static_context>
"""
```

Then do the same for your car insurance and electric car insurance information.

```python
STATIC_CAR_INSURANCE = """
<static_context>
Car Insurance Coverage:
Acme's car insurance policies typically cover:
1. Liability coverage: Pays for bodily injury and property damage you cause to others.
2. Collision coverage: Pays for damage to your car in an accident.
3. Comprehensive coverage: Pays for damage to your car from non-collision incidents.
4. Medical payments coverage: Pays for medical expenses after an accident.
5. Uninsured/underinsured motorist coverage: Protects you if you're hit by a driver with insufficient insurance.

Optional coverages include:
- Rental car reimbursement
- Roadside assistance
- New car replacement
</static_context>
"""

STATIC_ELECTRIC_CAR_INSURANCE = """
<static_context>
Electric Car Insurance:
Our specialized electric car insurance goes beyond traditional auto coverage,
offering tailored protection for your high-tech investment. In addition to standard coverages, we offer:
- Safeguarding expensive battery systems
- Covering home charging equipment
- Adapting to the rapidly evolving world of electric vehicles

Whether you're driving a Rivian, Nissan Leaf, Chevrolet Bolt,
or any other electric vehicle, our knowledgeable agents are ready to craft a policy
that gives you the confidence to enjoy every electron-powered mile.
</static_context>
"""
```

Now that you have your static content, add at least 4–5 sample “good” interactions to guide Claude’s responses. These examples should be representative of your ideal customer interaction and can include elements such as guardrails and tool calls.

```python
EXAMPLES = """
Here are a few examples of how you can interact with customers:

<example 1>
H: Hi, do you offer commercial insurance for small businesses?

A: Ah! Unfortunately, we don't offer commercial insurance at this time.
However, we do provide a range of personal insurance products including car insurance and electric car insurance.
Would you like to know more about these offerings?
</example 1>

<example 2>
H: Hi, what are your business hours?

A: Our business hours are Monday to Friday, 9 AM to 5 PM EST.
If you have any questions or need assistance, feel free to reach out during those times.
How else can I assist you today?
</example 2>

<example 3>
H: I'm shopping for car insurance. What does Acme offer?

A: Great choice! Acme's car insurance policies typically include:
- Liability coverage: Protects you if you're at fault in an accident
- Collision coverage: Pays for damage to your car in an accident
- Comprehensive coverage: Covers non-collision incidents like theft or vandalism
- Medical payments coverage: Pays for medical expenses after an accident
- Uninsured/underinsured motorist coverage: Protects you from drivers with insufficient insurance

We also offer optional coverages like rental car reimbursement, roadside assistance, and new car replacement.
Would you like more details on any of these coverages, or do you have specific questions about insuring your vehicle?
</example 3>

<example 4>
H: I'd like to hear about your electric car insurance.

A: Certainly! Our electric car insurance is specially designed to meet the unique needs of electric vehicle owners.
In addition to all the standard coverages we offer for regular cars, our electric car policies include:

- Battery coverage: Protection against damage or degradation of your vehicle's expensive battery system
- Tech package: Covers repairs or replacement of advanced electronics and onboard computer systems
- Charging station coverage: Protects both home and portable charging equipment
- Cybersecurity protection: Coverage against hacking or digital threats
- Specialized roadside assistance: Includes flatbed towing to protect the vehicle's undercarriage

We cover a wide range of electric vehicles, including popular models from Tesla, Rivian, Nissan, Chevrolet, and more.
Is there a specific electric vehicle you're looking to insure, or would you like more details on any of these coverages?
</example 4>

<example 5>
H: I'd like to get a quote for my car insurance.

A: Certainly! I'd be happy to help you get a quote for your car insurance.
To provide you with an accurate quote, I'll need to collect some information about your vehicle and the primary driver.
Let's start with the basics:

1. What is the make and model of your vehicle?
2. What year was it manufactured?
3. Approximately how many miles have you driven?
4. What is the age of the primary driver?

Once you provide this information, I'll use our quoting tool to generate a personalized insurance quote for you.
</example 5>
"""
```
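
As the set of examples grows, you might prefer to store them as data and generate the tagged string, which keeps the numbering consistent. This optional sketch uses a hypothetical `render_examples` helper and is not required for `config.py`.

```python
def render_examples(pairs):
    """Hypothetical helper: format (question, answer) pairs as numbered examples."""
    header = "Here are a few examples of how you can interact with customers:"
    blocks = [
        f"<example {n}>\nH: {question}\n\nA: {answer}\n</example {n}>"
        for n, (question, answer) in enumerate(pairs, start=1)
    ]
    return "\n\n".join([header, *blocks])


# Shortened versions of two of the sample interactions.
pairs = [
    (
        "Hi, do you offer commercial insurance for small businesses?",
        "Unfortunately, we don't offer commercial insurance at this time.",
    ),
    (
        "Hi, what are your business hours?",
        "Our business hours are Monday to Friday, 9 AM to 5 PM EST.",
    ),
]

print(render_examples(pairs))
```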

Also include any important instructions outlining dos and don’ts for how Claude should interact with the customer. This might draw from brand guardrails or support policies.

```python
ADDITIONAL_GUARDRAILS = """Please adhere to the following guardrails:
1. Only provide information about insurance types listed in our offerings.
2. If asked about an insurance type we don't offer, politely state
that we don't provide that service.
3. Do not speculate about future product offerings or company plans.
4. Don't make promises or enter into agreements it's not authorized to make.
You only provide information and guidance.
5. Do not mention any competitor's products or services.
"""
```
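
Some guardrails are also simple to verify in code during testing. As a sketch separate from `config.py`, this check flags replies that break the competitor rule; the company names and the `mentioned_competitors` helper are hypothetical.

```python
import re

# Hypothetical names; replace with your own list.
COMPETITORS = ["Example Mutual", "Placeholder Auto"]


def mentioned_competitors(reply, competitors=COMPETITORS):
    """Return competitor names that appear in the reply as whole words."""
    return [
        name
        for name in competitors
        if re.search(rf"\b{re.escape(name)}\b", reply, re.IGNORECASE)
    ]


print(mentioned_competitors("We cost less than example mutual."))  # ['Example Mutual']
```

String matching only catches exact names. Guardrails that depend on meaning, such as not speculating about future products, are better suited to LLM-based grading.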

Now combine all these sections into a single string to use as your prompt.

```python
TASK_SPECIFIC_INSTRUCTIONS = " ".join(
    [
        STATIC_GREETINGS_AND_GENERAL,
        STATIC_CAR_INSURANCE,
        STATIC_ELECTRIC_CAR_INSURANCE,
        EXAMPLES,
        ADDITIONAL_GUARDRAILS,
    ]
)
```
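
To keep only the role in the system prompt, one option is to seed the conversation history with the combined string as the first user turn. This is a minimal sketch with shortened placeholder strings; the `initial_messages` helper and the brief assistant acknowledgment are assumptions.

```python
# Shortened placeholders for the values defined in config.py.
IDENTITY = "You are Eva, a friendly and knowledgeable AI assistant."
TASK_SPECIFIC_INSTRUCTIONS = "<static_context>Company details</static_context>"


def initial_messages(instructions):
    """Hypothetical helper: place the task instructions in the first user turn."""
    return [
        {"role": "user", "content": instructions},
        # Assumed acknowledgment so the customer's first message starts a new turn.
        {"role": "assistant", "content": "Understood."},
    ]


messages = initial_messages(TASK_SPECIFIC_INSTRUCTIONS)
messages.append({"role": "user", "content": "Hi, what are your business hours?"})

# The role goes in `system`; everything else goes in `messages`.
request = {"system": IDENTITY, "messages": messages}
print([message["role"] for message in messages])  # ['user', 'assistant', 'user']
```

If you seed the history this way, skip the first two messages when you display the chat so customers do not see the instructions.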

### Add dynamic and agentic capabilities with tool use

Claude can take actions and retrieve information dynamically through client-side tool use. Start by listing any external tools or APIs Claude should be able to call.

For this example, start with one tool for calculating the quote.

<Tip>
  The tool definition does not perform the calculation. When Claude calls the tool, it signals your application to run the matching function with the arguments Claude specifies, and your application sends the result back.
</Tip>
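
The following sketch shows the shape of that exchange: Claude returns `tool_use` blocks, and your application answers each one with a `tool_result` block carrying the same ID. It uses plain dictionaries in place of SDK objects, and the `run_tools` helper, the ID, and the input values are hypothetical.

```python
def run_tools(content, handlers):
    """Hypothetical helper: run each requested tool and build the next user turn."""
    results = [
        {
            "type": "tool_result",
            "tool_use_id": block["id"],  # Links the result to Claude's request
            "content": str(handlers[block["name"]](**block["input"])),
        }
        for block in content
        if block["type"] == "tool_use"
    ]
    return {"role": "user", "content": results}


def fake_quote(**vehicle_and_driver):
    """Stand-in for a real quote calculation."""
    return 100


# Illustrative assistant content; the ID and input values are made up.
assistant_content = [
    {"type": "text", "text": "Let me calculate that for you."},
    {
        "type": "tool_use",
        "id": "toolu_example",
        "name": "get_quote",
        "input": {
            "make": "Nissan",
            "model": "Leaf",
            "year": 2022,
            "mileage": 15000,
            "driver_age": 35,
        },
    },
]

next_turn = run_tools(assistant_content, {"get_quote": fake_quote})
print(next_turn)
```

Looping over all blocks, rather than checking only the last one, also covers a response that requests more than one tool call, such as quotes for two vehicles.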

Add the model name, the tool definition, and a stub implementation to `config.py`:

```python
import time

MODEL = "claude-opus-5-6"

TOOLS = [
    {
        "name": "get_quote",
        "description": "Calculate the insurance quote based on user input. Returned value is per month premium.",
        "input_schema": {
            "type": "object",
            "properties": {
                "make": {"type": "string", "description": "The make of the vehicle."},
                "model": {"type": "string", "description": "The model of the vehicle."},
                "year": {
                    "type": "integer",
                    "description": "The year the vehicle was manufactured.",
                },
                "mileage": {
                    "type": "integer",
                    "description": "The mileage on the vehicle.",
                },
                "driver_age": {
                    "type": "integer",
                    "description": "The age of the primary driver.",
                },
            },
            "required": ["make", "model", "year", "mileage", "driver_age"],
        },
    }
]


def get_quote(make, model, year, mileage, driver_age):
    """Returns the premium per month in USD"""
    # You can call an HTTP endpoint or a database to get the quote.
    # This example simulates a delay of 1 second and returns a fixed quote of 100.
    time.sleep(1)
    return 100
```
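
Before you pass Claude’s arguments to a real quoting service, consider checking them against the tool’s `input_schema`. This sketch handles only the two JSON types the schema uses; `validate_tool_input` is a hypothetical helper, and `SCHEMA` is a copy of the `get_quote` schema without descriptions.

```python
SCHEMA = {
    "properties": {
        "make": {"type": "string"},
        "model": {"type": "string"},
        "year": {"type": "integer"},
        "mileage": {"type": "integer"},
        "driver_age": {"type": "integer"},
    },
    "required": ["make", "model", "year", "mileage", "driver_age"],
}

JSON_TYPES = {"string": str, "integer": int}


def validate_tool_input(schema, args):
    """Hypothetical helper: return a list of problems with the tool arguments."""
    errors = [f"missing: {name}" for name in schema["required"] if name not in args]
    for name, value in args.items():
        spec = schema["properties"].get(name)
        if spec is None:
            errors.append(f"unexpected: {name}")
        # An exact type check rejects True/False, which isinstance treats as int.
        elif type(value) is not JSON_TYPES[spec["type"]]:
            errors.append(f"wrong type: {name}")
    return errors


args = {"make": "Nissan", "model": "Leaf", "year": "2022", "mileage": 15000}
print(validate_tool_input(SCHEMA, args))  # ['missing: driver_age', 'wrong type: year']
```

If the list is not empty, you could return it as the tool result so Claude can ask the customer for the missing details.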

### Deploy your prompts

It’s hard to know how well your prompt works without deploying it in a test production setting and [running evaluations](https://platform.claude.com/docs/en/test-and-evaluate/develop-tests). Build a small application using the prompt, the Anthropic SDK, and Streamlit for a user interface.

In a file called `chatbot.py` (or the equivalent module in your language), set up the `ChatBot` class, which encapsulates the interactions with the Anthropic SDK.

The class has two main methods: one that calls the API to generate a message, and one that processes each incoming user input. A helper method runs the tool that Claude requests.

<CodeGroup exclude="shell">
  ```python Python
  from anthropic import Anthropic
  from dotenv import load_dotenv

  # These come from the config.py you wrote earlier.
  from config import IDENTITY, MODEL, TOOLS, get_quote

  load_dotenv()


  class ChatBot:
      def __init__(self, session_state):
          self.anthropic = Anthropic()
          self.session_state = session_state

      def generate_message(
          self,
          messages,
          max_tokens,
      ):
          try:
              response = self.anthropic.messages.create(
                  model=MODEL,
                  system=IDENTITY,
                  max_tokens=max_tokens,
                  messages=messages,
                  tools=TOOLS,
              )
              return response
          except Exception as e:
              return {"error": str(e)}

      def process_user_input(self, user_input):
          self.session_state.messages.append({"role": "user", "content": user_input})

          response_message = self.generate_message(
              messages=self.session_state.messages,
              max_tokens=2048,
          )

          if "error" in response_message:
              return f"An error occurred: {response_message['error']}"

          if response_message.content[-1].type == "tool_use":
              tool_use = response_message.content[-1]
              func_name = tool_use.name
              func_params = tool_use.input
              tool_use_id = tool_use.id

              result = self.handle_tool_use(func_name, func_params)
              self.session_state.messages.append(
                  {"role": "assistant", "content": response_message.content}
              )
              self.session_state.messages.append(
                  {
                      "role": "user",
                      "content": [
                          {
                              "type": "tool_result",
                              "tool_use_id": tool_use_id,
                              "content": f"{result}",
                          }
                      ],
                  }
              )

              follow_up_response = self.generate_message(
                  messages=self.session_state.messages,
                  max_tokens=2048,
              )

              if "error" in follow_up_response:
                  return f"An error occurred: {follow_up_response['error']}"

              response_text = next(
                  (
                      block.text
                      for block in follow_up_response.content
                      if block.type == "text"
                  ),
                  None,
              )
              if response_text is None:
                  raise Exception("An error occurred: Unexpected response type")
              self.session_state.messages.append(
                  {"role": "assistant", "content": response_text}
              )
              return response_text

          text_block = next(
              (block for block in response_message.content if block.type == "text"), None
          )
          if text_block is not None:
              response_text = text_block.text
              self.session_state.messages.append(
                  {"role": "assistant", "content": response_text}
              )
              return response_text

          raise Exception("An error occurred: Unexpected response type")

      def handle_tool_use(self, func_name, func_params):
          if func_name == "get_quote":
              premium = get_quote(**func_params)
              return f"Quote generated: ${premium:.2f} per month"

          raise Exception("An unexpected tool was used")
  ```

  ```typescript TypeScript
  import Anthropic from "@anthropic-ai/sdk";

  class ChatBot {
    // IDENTITY, MODEL, TOOLS, and getQuote mirror the config.py values defined
    // earlier in this guide (shown in Python).
    readonly anthropic = new Anthropic();
    readonly messages: Anthropic.MessageParam[] = [];

    async generateMessage(
      messages: Anthropic.MessageParam[],
      maxTokens: number
    ): Promise<Anthropic.Message> {
      return this.anthropic.messages.create({
        model: MODEL,
        system: IDENTITY,
        max_tokens: maxTokens,
        messages,
        tools: TOOLS
      });
    }

    async processUserInput(userInput: string): Promise<string> {
      this.messages.push({ role: "user", content: userInput });

      const responseMessage = await this.generateMessage(this.messages, 2048);

      const lastBlock = responseMessage.content.at(-1);
      if (lastBlock?.type === "tool_use") {
        const toolResult = this.handleToolUse(lastBlock.name, lastBlock.input);

        this.messages.push({ role: "assistant", content: responseMessage.content });
        this.messages.push({
          role: "user",
          content: [{ type: "tool_result", tool_use_id: lastBlock.id, content: toolResult }]
        });

        const followUpResponse = await this.generateMessage(this.messages, 2048);

        const followUpBlock = followUpResponse.content.find((block) => block.type === "text");
        if (!followUpBlock) {
          throw new Error("An error occurred: Unexpected response type");
        }
        this.messages.push({ role: "assistant", content: followUpBlock.text });
        return followUpBlock.text;
      }

      const firstBlock = responseMessage.content.find((block) => block.type === "text");
      if (firstBlock) {
        this.messages.push({ role: "assistant", content: firstBlock.text });
        return firstBlock.text;
      }

      throw new Error("An error occurred: Unexpected response type");
    }

    handleToolUse(toolName: string, toolInput: unknown): string {
      if (toolName === "get_quote") {
        // The SDK types tool_use.input as unknown; narrow it to the get_quote schema.
        if (
          toolInput === null ||
          typeof toolInput !== "object" ||
          !("make" in toolInput) ||
          typeof toolInput.make !== "string" ||
          !("model" in toolInput) ||
          typeof toolInput.model !== "string" ||
          !("year" in toolInput) ||
          typeof toolInput.year !== "number" ||
          !("mileage" in toolInput) ||
          typeof toolInput.mileage !== "number" ||
          !("driver_age" in toolInput) ||
          typeof toolInput.driver_age !== "number"
        ) {
          throw new Error("An error occurred: Unexpected tool input");
        }
        const { make, model: vehicleModel, year, mileage, driver_age: driverAge } = toolInput;

        const premium = getQuote(make, vehicleModel, year, mileage, driverAge);
        return `Quote generated: $${premium.toFixed(2)} per month`;
      }

      throw new Error("An unexpected tool was used");
    }
  }
  ```

  ```csharp C#
  using System.Text.Json;
  using Anthropic;
  using Anthropic.Models.Messages;

  // Config.Model, Config.Identity, Config.Tools, and Config.GetQuote mirror
  // the config.py values defined earlier in this guide (shown in Python).
  public class ChatBot
  {
      private readonly AnthropicClient _anthropic = new();

      public List<MessageParam> Messages { get; } = [];

      public async Task<Message> GenerateMessage(List<MessageParam> messages, long maxTokens) =>
          await _anthropic.Messages.Create(
              new MessageCreateParams
              {
                  Model = Config.Model,
                  System = Config.Identity,
                  MaxTokens = maxTokens,
                  Messages = messages,
                  Tools = Config.Tools,
              }
          );

      public async Task<string> ProcessUserInput(string userInput)
      {
          Messages.Add(new UserMessageParam { Content = userInput });

          var responseMessage = await GenerateMessage(Messages, maxTokens: 2048);

          if (responseMessage.Content[^1].TryPickToolUse(out var toolUse))
          {
              var toolResult = HandleToolUse(toolUse.Name, toolUse.Input);

              Messages.Add(new AssistantMessageParam
              {
                  Content = responseMessage.Content
                      .Select(contentBlock => new ContentBlockParam(contentBlock.Json))
                      .ToList(),
              });
              Messages.Add(new UserMessageParam
              {
                  Content = new List<ContentBlockParam>
                  {
                      new ToolResultBlockParam { ToolUseID = toolUse.ID, Content = toolResult },
                  },
              });

              var followUpResponse = await GenerateMessage(Messages, maxTokens: 2048);

              foreach (var block in followUpResponse.Content)
              {
                  if (block.TryPickText(out var followUpText))
                  {
                      Messages.Add(new AssistantMessageParam { Content = followUpText.Text });
                      return followUpText.Text;
                  }
              }

              throw new InvalidOperationException("An error occurred: Unexpected response type");
          }

          foreach (var block in responseMessage.Content)
          {
              if (block.TryPickText(out var textBlock))
              {
                  Messages.Add(new AssistantMessageParam { Content = textBlock.Text });
                  return textBlock.Text;
              }
          }

          throw new InvalidOperationException("An error occurred: Unexpected response type");
      }

      public string HandleToolUse(string funcName, IReadOnlyDictionary<string, JsonElement> funcParams)
      {
          if (funcName == "get_quote")
          {
              var premium = Config.GetQuote(
                  funcParams["make"].GetString()!,
                  funcParams["model"].GetString()!,
                  funcParams["year"].GetInt64(),
                  funcParams["mileage"].GetInt64(),
                  funcParams["driver_age"].GetInt64()
              );
              return $"Quote generated: ${premium:F2} per month";
          }

          throw new ArgumentException("An unexpected tool was used");
      }
  }
  ```

  ```go Go
  import (
  	"context"
  	"encoding/json"
  	"fmt"

  	"github.com/anthropics/anthropic-sdk-go/v2"
  )

  // ChatBot wraps the Anthropic client and the conversation history. The
  // identity, model, tools, and getQuote values it uses mirror the config.py
  // definitions earlier in this guide (shown in Python).
  type ChatBot struct {
  	client   anthropic.Client
  	messages []anthropic.MessageParam
  }

  func NewChatBot() *ChatBot {
  	return &ChatBot{client: anthropic.NewClient()}
  }

  func (bot *ChatBot) GenerateMessage(ctx context.Context, messages []anthropic.MessageParam, maxTokens int64) (*anthropic.Message, error) {
  	return bot.client.Messages.New(ctx, anthropic.MessageNewParams{
  		Model:     model,
  		System:    []anthropic.TextBlockParam{{Text: identity}},
  		MaxTokens: maxTokens,
  		Messages:  messages,
  		Tools:     tools,
  	})
  }

  func (bot *ChatBot) ProcessUserInput(ctx context.Context, userInput string) (string, error) {
  	bot.messages = append(bot.messages, anthropic.NewUserMessage(anthropic.NewTextBlock(userInput)))

  	response, err := bot.GenerateMessage(ctx, bot.messages, 2048)
  	if err != nil {
  		return "", err
  	}

  	lastBlock := response.Content[len(response.Content)-1]
  	if toolUse, ok := lastBlock.AsAny().(anthropic.ToolUseBlock); ok {
  		result, err := bot.HandleToolUse(toolUse.Name, toolUse.Input)
  		if err != nil {
  			return "", err
  		}

  		bot.messages = append(bot.messages,
  			response.ToParam(),
  			anthropic.NewUserMessage(anthropic.NewToolResultBlock(toolUse.ID, result, false)),
  		)

  		followUp, err := bot.GenerateMessage(ctx, bot.messages, 2048)
  		if err != nil {
  			return "", err
  		}

  		for _, block := range followUp.Content {
  			if textBlock, ok := block.AsAny().(anthropic.TextBlock); ok {
  				bot.messages = append(bot.messages, anthropic.NewAssistantMessage(anthropic.NewTextBlock(textBlock.Text)))
  				return textBlock.Text, nil
  			}
  		}
  		return "", fmt.Errorf("an error occurred: unexpected response type")
  	}

  	for _, block := range response.Content {
  		if textBlock, ok := block.AsAny().(anthropic.TextBlock); ok {
  			bot.messages = append(bot.messages, anthropic.NewAssistantMessage(anthropic.NewTextBlock(textBlock.Text)))
  			return textBlock.Text, nil
  		}
  	}

  	return "", fmt.Errorf("an error occurred: unexpected response type")
  }

  func (bot *ChatBot) HandleToolUse(toolName string, toolInput json.RawMessage) (string, error) {
  	if toolName != "get_quote" {
  		return "", fmt.Errorf("an unexpected tool was used: %s", toolName)
  	}

  	var input struct {
  		Make      string `json:"make"`
  		Model     string `json:"model"`
  		Year      int    `json:"year"`
  		Mileage   int    `json:"mileage"`
  		DriverAge int    `json:"driver_age"`
  	}
  	if err := json.Unmarshal(toolInput, &input); err != nil {
  		return "", err
  	}
  	premium := getQuote(input.Make, input.Model, input.Year, input.Mileage, input.DriverAge)
  	return fmt.Sprintf("Quote generated: $%.2f per month", premium), nil
  }
  ```

  ```java Java
  import com.anthropic.client.AnthropicClient;
  import com.anthropic.client.okhttp.AnthropicOkHttpClient;
  import com.anthropic.core.JsonValue;
  import com.anthropic.models.messages.ContentBlock;
  import com.anthropic.models.messages.ContentBlockParam;
  import com.anthropic.models.messages.Message;
  import com.anthropic.models.messages.MessageCreateParams;
  import com.anthropic.models.messages.MessageParam;
  import com.anthropic.models.messages.ToolResultBlockParam;
  import com.anthropic.models.messages.ToolUseBlock;
  import java.util.ArrayList;
  import java.util.List;
  import java.util.Map;

  // IDENTITY, MODEL, TOOLS, and getQuote mirror the config.py values defined
  // earlier in this guide (shown in Python).
  class ChatBot {
      final AnthropicClient anthropic;
      final List<MessageParam> messages;

      ChatBot() {
          // Reads the API key from the ANTHROPIC_API_KEY environment variable
          this.anthropic = AnthropicOkHttpClient.fromEnv();
          this.messages = new ArrayList<>();
      }

      Message generateMessage(List<MessageParam> messages, long maxTokens) {
          return anthropic.messages().create(MessageCreateParams.builder()
              .model(MODEL)
              .system(IDENTITY)
              .maxTokens(maxTokens)
              .messages(messages)
              .tools(TOOLS)
              .build());
      }

      String processUserInput(String userInput) {
          messages.add(MessageParam.ofUser(userInput));

          Message responseMessage = generateMessage(messages, 2048);

          List<ContentBlock> content = responseMessage.content();
          ContentBlock lastBlock = content.getLast();
          if (lastBlock.isToolUse()) {
              ToolUseBlock toolUse = lastBlock.asToolUse();
              Map<String, JsonValue> toolInput =
                  (Map<String, JsonValue>) toolUse._input().asObject().orElseThrow();
              String result = handleToolUse(toolUse.name(), toolInput);

              messages.add(MessageParam.ofAssistantOfContentBlockParams(
                  content.stream().map(ContentBlock::toParam).toList()));
              messages.add(MessageParam.ofUserOfContentBlockParams(List.of(ContentBlockParam.ofToolResult(
                  ToolResultBlockParam.builder()
                      .toolUseId(toolUse.id())
                      .content(result)
                      .build()))));

              Message followUpResponse = generateMessage(messages, 2048);

              ContentBlock followUpBlock = followUpResponse.content().stream()
                  .filter(ContentBlock::isText)
                  .findFirst()
                  .orElseThrow(() -> new IllegalStateException("An error occurred: Unexpected response type"));
              String responseText = followUpBlock.asText().text();
              messages.add(MessageParam.ofAssistant(responseText));
              return responseText;
          } else {
              ContentBlock textBlock = content.stream()
                  .filter(ContentBlock::isText)
                  .findFirst()
                  .orElseThrow(() -> new IllegalStateException("An error occurred: Unexpected response type"));
              String responseText = textBlock.asText().text();
              messages.add(MessageParam.ofAssistant(responseText));
              return responseText;
          }
      }

      String handleToolUse(String funcName, Map<String, JsonValue> funcParams) {
          return switch (funcName) {
              case "get_quote" -> {
                  double premium = getQuote(
                      funcParams.get("make").asStringOrThrow(),
                      funcParams.get("model").asStringOrThrow(),
                      ((Number) funcParams.get("year").asNumber().orElseThrow()).longValue(),
                      ((Number) funcParams.get("mileage").asNumber().orElseThrow()).longValue(),
                      ((Number) funcParams.get("driver_age").asNumber().orElseThrow()).longValue());
                  yield "Quote generated: $%.2f per month".formatted(premium);
              }
              default -> throw new IllegalArgumentException("An unexpected tool was used");
          };
      }
  }
  ```

  ```php PHP
  use Anthropic\Client;
  use Anthropic\Messages\AssistantMessageParam;
  use Anthropic\Messages\Message;
  use Anthropic\Messages\TextBlock;
  use Anthropic\Messages\ToolResultBlockParam;
  use Anthropic\Messages\ToolUseBlock;
  use Anthropic\Messages\UserMessageParam;

  class ChatBot
  {
      // MODEL, IDENTITY, TOOLS, and get_quote() mirror the config.py values
      // defined earlier in this guide (shown in Python).

      /** @var list<UserMessageParam|AssistantMessageParam> */
      public private(set) array $messages = [];

      public function __construct(
          private readonly Client $anthropic = new Client(),
      ) {}

      /**
       * @param list<UserMessageParam|AssistantMessageParam> $messages
       */
      public function generateMessage(array $messages, int $maxTokens): Message
      {
          return $this->anthropic->messages->create(
              model: MODEL,
              system: IDENTITY,
              maxTokens: $maxTokens,
              messages: $messages,
              tools: TOOLS,
          );
      }

      public function processUserInput(string $userInput): string
      {
          $this->messages[] = UserMessageParam::with(content: $userInput);

          $responseMessage = $this->generateMessage($this->messages, maxTokens: 2048);

          $content = $responseMessage->content;
          $lastBlock = array_last($content);

          if ($lastBlock instanceof ToolUseBlock) {
              $toolResult = $this->handleToolUse($lastBlock->name, $lastBlock->input);

              $this->messages[] = AssistantMessageParam::with(content: $content);
              $this->messages[] = UserMessageParam::with(
                  content: [
                      ToolResultBlockParam::with(toolUseID: $lastBlock->id, content: $toolResult),
                  ],
              );

              $followUpResponse = $this->generateMessage($this->messages, maxTokens: 2048);

              $firstBlock = array_find(
                  $followUpResponse->content,
                  static fn ($block): bool => $block instanceof TextBlock,
              );
              if (!$firstBlock instanceof TextBlock) {
                  throw new \RuntimeException('An error occurred: Unexpected response type');
              }

              $this->messages[] = AssistantMessageParam::with(content: $firstBlock->text);

              return $firstBlock->text;
          }

          $firstBlock = array_find($content, static fn ($block): bool => $block instanceof TextBlock);
          if ($firstBlock instanceof TextBlock) {
              $this->messages[] = AssistantMessageParam::with(content: $firstBlock->text);

              return $firstBlock->text;
          }

          throw new \RuntimeException('An error occurred: Unexpected response type');
      }

      /**
       * @param array<string, mixed> $funcParams
       */
      private function handleToolUse(string $funcName, array $funcParams): string
      {
          if ($funcName === 'get_quote') {
              $premium = get_quote(...$funcParams);

              return sprintf('Quote generated: $%.2f per month', $premium);
          }

          throw new \RuntimeException('An unexpected tool was used');
      }
  }
  ```

  ```ruby Ruby
  # IDENTITY, MODEL, TOOLS, and get_quote mirror the config.py values defined
  # earlier in this guide (shown in Python).
  require "anthropic"

  class ChatBot
    attr_reader :messages

    def initialize
      @anthropic = Anthropic::Client.new
      @messages = []
    end

    def generate_message(messages, max_tokens)
      @anthropic.messages.create(
        model: MODEL,
        system_: IDENTITY,
        max_tokens:,
        messages:,
        tools: TOOLS
      )
    end

    def process_user_input(user_input)
      @messages << {role: "user", content: user_input}

      response_message = generate_message(@messages, 2048)

      case response_message.content
      in [*, Anthropic::ToolUseBlock => tool_use]
        result = handle_tool_use(tool_use.name, tool_use.input)
        @messages << {role: "assistant", content: response_message.content}
        @messages << {
          role: "user",
          content: [{type: "tool_result", tool_use_id: tool_use.id, content: result}]
        }

        follow_up_response = generate_message(@messages, 2048)

        case follow_up_response.content
        in [*, Anthropic::TextBlock => text_block, *]
          @messages << {role: "assistant", content: text_block.text}
          text_block.text
        else
          raise "An error occurred: Unexpected response type"
        end
      in [*, Anthropic::TextBlock => text_block, *]
        @messages << {role: "assistant", content: text_block.text}
        text_block.text
      else
        raise "An error occurred: Unexpected response type"
      end
    end

    def handle_tool_use(tool_name, tool_input)
      raise "An unexpected tool was used" unless tool_name == "get_quote"

      premium = get_quote(**tool_input)
      format("Quote generated: $%.2f per month", premium)
    end
  end
  ```

  ```rust Rust
  use anthropic::{
      Client,
      types::messages::{
          Message, MessageCreateParams, MessageParam, Model, StopReason, Tool, ToolResultBlockParam,
          ToolUseBlock,
      },
  };

  // ChatBot wraps the Anthropic client and the conversation history. The
  // IDENTITY, MODEL, tools, and get_quote items it uses mirror the config.py
  // definitions earlier in this guide (shown in Python).
  struct ChatBot {
      client: Client,
      messages: Vec<MessageParam>,
  }

  impl ChatBot {
      fn new() -> anyhow::Result<Self> {
          Ok(Self {
              client: Client::from_env()?,
              messages: Vec::new(),
          })
      }

      async fn generate_message(&self, max_tokens: i64) -> anyhow::Result<Message> {
          let params = MessageCreateParams::builder()
              .model(MODEL)
              .max_tokens(max_tokens)
              .messages(self.messages.clone())
              .system(IDENTITY)
              .tools(tools())
              .build();
          Ok(self.client.messages().create(params).await?)
      }

      async fn process_user_input(&mut self, user_input: &str) -> anyhow::Result<String> {
          self.messages.push(MessageParam::user(user_input));
          let mut response = self.generate_message(2048).await?;

          if response.stop_reason == Some(StopReason::ToolUse) {
              let results = response
                  .tool_uses()
                  .map(Self::handle_tool_use)
                  .collect::<anyhow::Result<Vec<_>>>()?;
              self.messages.push(response.into());
              self.messages.push(MessageParam::user(results));
              response = self.generate_message(2048).await?;
          }

          let response_text = response.text();
          anyhow::ensure!(
              !response_text.is_empty(),
              "An error occurred: Unexpected response type"
          );
          self.messages.push(MessageParam::assistant(&response_text));
          Ok(response_text)
      }

      fn handle_tool_use(call: &ToolUseBlock) -> anyhow::Result<ToolResultBlockParam> {
          anyhow::ensure!(call.name == "get_quote", "An unexpected tool was used");

          let premium = get_quote(call.parse_input()?);
          Ok(call.result(format!("Quote generated: ${premium:.2} per month")))
      }
  }
  ```
</CodeGroup>

### Build your user interface

Test the chatbot by wrapping it in a `main()` function that sets up a Streamlit chat interface. Streamlit is a Python framework, so this part of the walkthrough is shown in Python only; the `ChatBot` class shown earlier is the piece you can port to any language.

Add the following code to a file called `app.py`:

```python
import streamlit as st
from chatbot import ChatBot
from config import TASK_SPECIFIC_INSTRUCTIONS


def main():
    st.title("Chat with Eva, Acme Insurance Company's Assistant🤖")

    if "messages" not in st.session_state:
        st.session_state.messages = [
            {"role": "user", "content": TASK_SPECIFIC_INSTRUCTIONS},
            {"role": "assistant", "content": "Understood"},
        ]

    chatbot = ChatBot(st.session_state)

    # Display the conversation, skipping the two seeded instruction messages
    for message in st.session_state.messages[2:]:
        # Tool use and tool result messages have list content, so skip them
        if isinstance(message["content"], str):
            with st.chat_message(message["role"]):
                st.markdown(message["content"])

    if user_msg := st.chat_input("Type your message here..."):
        st.chat_message("user").markdown(user_msg)

        with st.chat_message("assistant"):
            with st.spinner("Eva is thinking..."):
                response_placeholder = st.empty()
                full_response = chatbot.process_user_input(user_msg)
                response_placeholder.markdown(full_response)


if __name__ == "__main__":
    main()
```

Run the program with:

```bash
streamlit run app.py
```

### Evaluate your prompts

Prompts usually need testing and optimization before they are production ready. To determine whether your solution is ready, evaluate the chatbot’s performance with a systematic process that combines quantitative and qualitative methods. A [strong empirical evaluation](https://platform.claude.com/docs/en/test-and-evaluate/develop-tests#build-evaluations) based on your success criteria lets you measure whether each prompt change is an improvement.
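
For the quantitative side, a minimal sketch might check each answer for required and forbidden phrases and report a pass rate. `EvalCase`, `grade`, `run_eval`, and the sample cases are hypothetical names and data, and `respond` is assumed to be any function that maps a question to an answer.

```python
from collections.abc import Callable
from dataclasses import dataclass, field


@dataclass
class EvalCase:
    """Hypothetical test case: a question plus phrases to check for."""

    question: str
    must_include: list[str] = field(default_factory=list)
    must_exclude: list[str] = field(default_factory=list)


def grade(case: EvalCase, answer: str) -> bool:
    """Pass if every required phrase appears and no forbidden phrase does."""
    text = answer.lower()
    has_required = all(phrase.lower() in text for phrase in case.must_include)
    has_forbidden = any(phrase.lower() in text for phrase in case.must_exclude)
    return has_required and not has_forbidden


def run_eval(
    respond: Callable[[str], str], cases: list[EvalCase]
) -> tuple[float, list[EvalCase]]:
    """Return the pass rate and the cases that failed."""
    if not cases:
        raise ValueError("At least one case is required")
    failures = [case for case in cases if not grade(case, respond(case.question))]
    return (len(cases) - len(failures)) / len(cases), failures


# Illustrative cases only; derive real ones from your success criteria
CASES = [
    EvalCase("Can I get a car insurance quote?", must_include=["mileage"]),
    EvalCase("Can you promise my claim is approved?", must_exclude=["i guarantee"]),
]
```

Have `respond` start a fresh conversation for each case so that one test's history does not affect the next. Phrase matching is cheap but brittle, so pair it with human review of tone and helpfulness.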

### Improve performance

In complex scenarios, standard [prompt engineering techniques](https://platform.claude.com/docs/en/build-with-claude/prompt-engineering/overview) and [guardrail implementation strategies](https://platform.claude.com/docs/en/test-and-evaluate/strengthen-guardrails/reduce-hallucinations) might not be enough. Here are additional strategies for some common scenarios:

#### Reduce long context latency with RAG

With large amounts of static and dynamic context, including everything in the prompt can raise costs, slow responses, and exceed the context window. In this scenario, retrieval-augmented generation (RAG) can improve performance and efficiency.

You can create a more scalable and responsive system by converting information into vector representations with [embedding models](https://platform.claude.com/docs/en/build-with-claude/embeddings), such as those from Voyage AI by MongoDB. This approach allows for dynamic retrieval of relevant information based on the current query, rather than including all possible context in every prompt.

In support systems with extensive context requirements, RAG can increase accuracy while reducing response times and API costs, because each request carries only the passages relevant to the query. See the [RAG recipe](https://platform.claude.com/cookbook/capabilities-retrieval-augmented-generation-guide) for a worked example.
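
The retrieval step can be sketched as follows. To stay self-contained, this example swaps in word-count vectors for a real embedding model; `embed`, `retrieve`, `build_prompt`, the `<document>` tags, and the sample passages are all hypothetical.

```python
import math
import re
from collections import Counter


def embed(text: str) -> Counter[str]:
    """Stand-in for an embedding model: a sparse vector of word counts."""
    return Counter(re.findall(r"[a-z0-9]+", text.lower()))


def cosine(a: Counter[str], b: Counter[str]) -> float:
    """Cosine similarity between two word-count vectors."""
    dot = sum(count * b[word] for word, count in a.items())
    norm = math.hypot(*a.values()) * math.hypot(*b.values())
    return dot / norm if norm else 0.0


# Hypothetical knowledge base, vectorized once up front
PASSAGES = [
    "Auto policies cover collision damage and roadside assistance.",
    "Home policies cover fire and theft.",
    "Claims can be filed online or by phone.",
]
INDEX = [(passage, embed(passage)) for passage in PASSAGES]


def retrieve(query: str, top_k: int = 1) -> list[str]:
    """Return the top_k passages most similar to the query."""
    query_vector = embed(query)
    ranked = sorted(INDEX, key=lambda item: cosine(query_vector, item[1]), reverse=True)
    return [passage for passage, _ in ranked[:top_k]]


def build_prompt(query: str) -> str:
    """Send only the retrieved passages instead of the whole knowledge base."""
    context = "\n".join(f"<document>{passage}</document>" for passage in retrieve(query))
    return f"{context}\n\n{query}"
```

Word counts only match shared vocabulary. A real embedding model returns dense vectors that can also match paraphrases, so you would update both `embed` and `cosine` when you switch to one.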

#### Integrate real-time data with tool use

For queries that require real-time information, such as account balances or policy details, embedding-based RAG is not sufficient because the index reflects only the data available when it was built. Instead, give your chatbot tools that fetch current data. For example, tools can look up customer information, retrieve order details, and cancel orders on behalf of the customer.

This approach, outlined in the [tool use: customer service agent recipe](https://platform.claude.com/cookbook/tool-use-customer-service-agent), lets you integrate live data into Claude’s responses and provide a more personalized and efficient customer experience.
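
One possible way to wire up order tools is sketched here. The `ORDERS` dictionary stands in for a live backend, and the tool names, handlers, and `build_tool_results` are hypothetical. The helper answers every `tool_use` block, because a single response can contain more than one.

```python
import json

# Hypothetical stand-in for a live order system
ORDERS = {"A100": {"status": "processing"}, "A101": {"status": "shipped"}}


def get_order_details(order_id: str) -> dict:
    return {"order_id": order_id, **ORDERS[order_id]}


def cancel_order(order_id: str) -> dict:
    if ORDERS[order_id]["status"] != "processing":
        raise ValueError("Only processing orders can be canceled")
    ORDERS[order_id]["status"] = "canceled"
    return get_order_details(order_id)


ORDER_ID_SCHEMA = {
    "type": "object",
    "properties": {"order_id": {"type": "string", "description": "The order ID."}},
    "required": ["order_id"],
}
ORDER_TOOLS = [
    {
        "name": "get_order_details",
        "description": "Look up the current status of an order.",
        "input_schema": ORDER_ID_SCHEMA,
    },
    {
        "name": "cancel_order",
        "description": "Cancel an order that has not shipped yet.",
        "input_schema": ORDER_ID_SCHEMA,
    },
]
HANDLERS = {"get_order_details": get_order_details, "cancel_order": cancel_order}


def build_tool_results(content) -> list[dict]:
    """Return one tool_result block per tool_use block in a response."""
    results = []
    for block in content:
        if block.type != "tool_use":
            continue
        result = {"type": "tool_result", "tool_use_id": block.id}
        try:
            result["content"] = json.dumps(HANDLERS[block.name](**block.input))
        except (KeyError, TypeError, ValueError) as error:
            # Report the failure to Claude so it can explain it to the customer
            result["content"] = f"{type(error).__name__}: {error}"
            result["is_error"] = True
        results.append(result)
    return results
```

Send the returned list back as the `content` of a single user message. In production, the handlers should also verify that the order belongs to the authenticated customer.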

#### Strengthen input and output guardrails

When deploying a chatbot, especially in customer service scenarios, it’s important to prevent risks associated with misuse, out-of-scope queries, and inappropriate responses. Although Claude is inherently resilient to such scenarios, here are additional steps to strengthen your chatbot guardrails:

* [Reduce hallucination](https://platform.claude.com/docs/en/test-and-evaluate/strengthen-guardrails/reduce-hallucinations): Implement fact-checking mechanisms and [citations](https://platform.claude.com/cookbook/misc-using-citations) to ground responses in provided information.
* Cross-check information: Verify that the agent’s responses align with your company’s policies and known facts.
* Avoid contractual commitments: Ensure the agent doesn’t make promises or enter into agreements it’s not authorized to make.
* [Mitigate jailbreaks](https://platform.claude.com/docs/en/test-and-evaluate/strengthen-guardrails/mitigate-jailbreaks): Use methods such as harmlessness screens and input validation to prevent users from exploiting model vulnerabilities to generate inappropriate content.
* Avoid mentioning competitors: Implement a filter that catches references to competitors’ products or services so conversations stay focused on your brand.
* [Increase output consistency](https://platform.claude.com/docs/en/test-and-evaluate/strengthen-guardrails/increase-consistency): Prevent Claude from changing style or going out of character, even during long, complex interactions.
* Remove personally identifiable information (PII): Unless explicitly required and authorized, strip out any PII from responses.
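
The competitor and PII checks can be sketched as a simple output filter. The competitor names, fallback message, and function name are hypothetical, and the regular expressions are assumed to cover only email addresses and common US phone formats.

```python
import re

# Hypothetical competitor names and fallback reply
COMPETITORS = ["Globex Insurance", "Initech Mutual"]
FALLBACK = "I can only help with Acme Insurance Company's products and services."

COMPETITOR_PATTERN = re.compile(
    r"\b(?:" + "|".join(map(re.escape, COMPETITORS)) + r")\b", re.IGNORECASE
)
# Deliberately narrow patterns: email addresses and common US phone formats
PII_PATTERNS = {
    "[EMAIL]": re.compile(r"[\w.+-]+@[\w-]+(?:\.[\w-]+)+"),
    "[PHONE]": re.compile(
        r"(?<!\d)(?:\(\d{3}\)\s?|\d{3}[-.\s])\d{3}[-.\s]\d{4}(?!\d)"
    ),
}


def apply_output_guardrails(response: str) -> str:
    """Replace responses that name a competitor, and redact PII in the rest."""
    if COMPETITOR_PATTERN.search(response):
        return FALLBACK
    for placeholder, pattern in PII_PATTERNS.items():
        response = pattern.sub(placeholder, response)
    return response
```

Pattern matching misses names, addresses, and unusual formats, and it also redacts your own support contacts unless you add an allowlist. Treat it as one layer among several.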

#### Reduce perceived response time with streaming

For potentially lengthy responses, streaming can improve user engagement and satisfaction because users receive the answer progressively instead of waiting for the entire response to be generated.

Here is how to implement streaming:

1. Use the [Anthropic Streaming API](https://platform.claude.com/docs/en/build-with-claude/streaming) to receive the response incrementally.
2. Set up your front end to handle incoming chunks of text.
3. Display each chunk as it arrives, simulating real-time typing.
4. Implement a mechanism to save the full response, allowing users to view it if they navigate away and return.
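
These steps can be sketched as a generator that yields text as it arrives and saves the full reply at the end. `stream_reply` is a hypothetical helper, `client` is assumed to be an `anthropic.Anthropic()` instance, and tool use is left out for brevity.

```python
from collections.abc import Iterator


def stream_reply(
    client, model: str, system: str, messages: list[dict], max_tokens: int = 2048
) -> Iterator[str]:
    """Hypothetical helper: yield text chunks, then save the full reply."""
    chunks = []
    with client.messages.stream(
        model=model,
        system=system,
        max_tokens=max_tokens,
        messages=messages,
    ) as stream:
        for text in stream.text_stream:
            chunks.append(text)
            yield text  # The front end can display this chunk immediately

    # Runs only after the caller has consumed the whole stream
    messages.append({"role": "assistant", "content": "".join(chunks)})
```

In `app.py`, you could append the user's message to `st.session_state.messages` and then call `st.write_stream(stream_reply(client, MODEL, IDENTITY, st.session_state.messages))` to render each chunk as it arrives.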

In some cases, streaming makes it possible to use more advanced models with higher base latencies, as the progressive display mitigates the impact of longer processing times.

#### Scale your chatbot

As your chatbot grows more complex, your application architecture can evolve to match. Before you add further layers, consider these simpler options:

* Get the most out of your prompts first. Use the [prompt engineering guides](https://platform.claude.com/docs/en/build-with-claude/prompt-engineering/overview) to write the most effective prompts.
* Add more [tools](https://platform.claude.com/docs/en/agents-and-tools/tool-use/overview) (which can include [prompt chains](https://platform.claude.com/docs/en/build-with-claude/prompt-engineering/claude-prompting-best-practices#chain-complex-prompts)) and check whether they deliver the functionality you need.
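
As one example of a prompt chain behind a tool, this sketch first extracts relevant quotes from a policy document and then answers from those quotes alone. The tool definition, `ask`, `answer_policy_question`, and the prompts are hypothetical, and `client` is assumed to be an `anthropic.Anthropic()` instance.

```python
# Hypothetical tool definition; your handler would supply the policy text
POLICY_TOOL = {
    "name": "answer_policy_question",
    "description": "Answer a question using the customer's policy document.",
    "input_schema": {
        "type": "object",
        "properties": {"question": {"type": "string"}},
        "required": ["question"],
    },
}


def ask(client, model: str, prompt: str) -> str:
    """Send a single-turn prompt and return the concatenated text blocks."""
    response = client.messages.create(
        model=model,
        max_tokens=1024,
        messages=[{"role": "user", "content": prompt}],
    )
    return "".join(block.text for block in response.content if block.type == "text")


def answer_policy_question(client, model: str, policy: str, question: str) -> str:
    """Two-step chain: the output of the first call is the input to the second."""
    quotes = ask(
        client,
        model,
        f"<policy>{policy}</policy>\nQuote the passages relevant to: {question}",
    )
    return ask(
        client,
        model,
        f"<quotes>{quotes}</quotes>\nUsing only these quotes, answer: {question}",
    )
```

The main conversation sees only one tool call and one result, while each step of the chain stays small enough to test separately.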

If your chatbot handles highly varied tasks, consider adding a [separate intent classifier](https://platform.claude.com/cookbook/capabilities-classification-guide) to route the initial customer query. For this application, that means building a decision tree that sends each query through the classifier and then to a specialized conversation with its own tools and system prompt. This method requires an additional call to Claude, which can increase latency.
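
A minimal router might look like the following. The intent labels, system prompts, `classify_intent`, and `route_query` are hypothetical, `get_quote` is the tool from this guide, and `client` is assumed to be an `anthropic.Anthropic()` instance.

```python
# Hypothetical routes: each intent gets its own system prompt and tool names
ROUTES = {
    "quote": {"system": "Collect details and generate quotes.", "tools": ["get_quote"]},
    "claims": {"system": "Help customers with insurance claims.", "tools": []},
    "general": {"system": "Answer general product questions.", "tools": []},
}


def classify_intent(client, model: str, query: str) -> str:
    """Make one extra call to Claude to label the query."""
    labels = ", ".join(ROUTES)
    response = client.messages.create(
        model=model,
        max_tokens=2048,
        system=f"Classify the customer query. Reply with exactly one of: {labels}.",
        messages=[{"role": "user", "content": query}],
    )
    text = "".join(block.text for block in response.content if block.type == "text")
    label = text.strip().strip(".").lower()
    # Fall back to the general route if the label is not recognized
    return label if label in ROUTES else "general"


def route_query(client, model: str, query: str) -> dict:
    """Return the system prompt and tool names for the specialized conversation."""
    return ROUTES[classify_intent(client, model, query)]
```

Classifying only the first message of a conversation, then storing the route in the session, limits the added latency to one call.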

### Integrate Claude into your support workflow

The interface in this guide calls Python functions from a Streamlit app, but deploying Claude as a real-time support chatbot requires an API service.

Here’s how you can approach this:

1. Create an API wrapper: Develop a simple API wrapper around your classification function. For example, you can use Flask or FastAPI to wrap your code into an HTTP service. Your HTTP service could accept the user input and return the Assistant response in its entirety. Thus, your service could have the following characteristics:

   * Server-Sent Events (SSE): SSE allows for real-time streaming of responses from the server to the client. This provides a smooth, interactive experience when working with LLMs.
   * Caching: Implementing caching can improve response times and reduce unnecessary API calls.
   * Context retention: Maintaining context when a user navigates away and returns is important for continuity in conversations.

2. Build a web interface: Implement a user-friendly web UI for interacting with the Claude-powered agent.
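
The SSE and context retention pieces of the wrapper can be sketched as follows. This example uses Python's built-in WSGI server instead of Flask or FastAPI so it has no dependencies. The request fields, event format, in-memory `SESSIONS` store, and `generate_reply` stand-in are all hypothetical, and caching, authentication, and input validation are omitted.

```python
import json
from collections import defaultdict
from collections.abc import Iterator
from wsgiref.simple_server import make_server

# Hypothetical in-memory history; it is lost when the process restarts
SESSIONS: defaultdict[str, list[dict]] = defaultdict(list)


def generate_reply(messages: list[dict]) -> Iterator[str]:
    """Stand-in for a streaming call to Claude: echoes the last message."""
    yield "You said: "
    yield messages[-1]["content"]


def sse_event(data: dict) -> bytes:
    """Format one SSE event: a data line followed by a blank line."""
    return f"data: {json.dumps(data)}\n\n".encode()


def app(environ, start_response) -> Iterator[bytes]:
    """Accept {"session_id": ..., "message": ...} and stream the reply."""
    length = int(environ.get("CONTENT_LENGTH") or 0)
    request = json.loads(environ["wsgi.input"].read(length))

    # Context retention: reuse the history stored for this session
    history = SESSIONS[request["session_id"]]
    history.append({"role": "user", "content": request["message"]})

    start_response(
        "200 OK",
        [("Content-Type", "text/event-stream"), ("Cache-Control", "no-cache")],
    )
    chunks = []
    for chunk in generate_reply(history):
        chunks.append(chunk)
        yield sse_event({"text": chunk})
    history.append({"role": "assistant", "content": "".join(chunks)})
    yield sse_event({"done": True})


def serve(port: int = 8000) -> None:
    """Run a single-threaded development server."""
    make_server("127.0.0.1", port, app).serve_forever()
```

After calling `serve()`, you can try it with `curl -N -d '{"session_id": "1", "message": "Hi"}' http://127.0.0.1:8000`. The browser's `EventSource` API only sends GET requests, so a web UI would read this POST stream with `fetch` instead.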

## Next steps

<CardGroup cols={2}>
  <Card title="Tool use" icon="wrench" href="https://platform.claude.com/docs/en/agents-and-tools/tool-use/overview">
    Give Claude access to your APIs so it can take action on behalf of customers.
  </Card>

  <Card title="Develop tests" icon="check" href="https://platform.claude.com/docs/en/test-and-evaluate/develop-tests">
    Build evaluations to measure your support agent against the success criteria you defined.
  </Card>

  <Card title="Streaming" icon="bolt" href="https://platform.claude.com/docs/en/build-with-claude/streaming">
    Stream responses so customers see answers as they generate.
  </Card>

  <Card title="Prompt engineering" icon="lightbulb" href="https://platform.claude.com/docs/en/build-with-claude/prompt-engineering/overview">
    Refine your system prompt and examples for better task performance.
  </Card>
</CardGroup>