---
title: Legal summarization
url: https://platform.claude.com/docs/en/about-claude/use-case-guides/legal-summarization
description: This guide shows how to use Claude to summarize legal documents, extract key information, and speed up legal research. With Claude, you can streamline contract review, litigation prep, and regulatory work, saving time while supporting accuracy in your legal processes.
---

> Visit the [summarization recipe](https://platform.claude.com/cookbook/capabilities-summarization-guide) in the Claude Cookbook to see an example legal summarization implementation using Claude.

## Before building with Claude

### Decide whether to use Claude for legal summarization

The following indicators suggest that an LLM such as Claude is a good fit for summarizing your legal documents:

<AccordionGroup>
  <Accordion title="You want to review a high volume of documents efficiently and affordably">
    Manual document review at scale is slow and expensive. Claude can process and summarize large sets of legal documents quickly, which reduces both the time and the cost of review. This is particularly valuable for high-volume tasks such as due diligence, contract analysis, and litigation discovery.
  </Accordion>

  <Accordion title="You need automated extraction of key metadata">
    Claude can extract and categorize metadata from legal documents, such as the parties involved, dates, contract terms, and specific clauses. This metadata makes large document sets easier to search, analyze, and manage. It’s especially useful for contract management, compliance checks, and building searchable databases of legal information.
  </Accordion>

  <Accordion title="You want to generate clear, concise, and standardized summaries">
    Claude can generate structured summaries that follow a format you define, so legal professionals can quickly grasp the key points of each document. Standardized summaries are easier to read and to compare across documents, especially when the source text contains complex legal language or technical jargon.
  </Accordion>

  <Accordion title="You need precise citations for your summaries">
    Legal summaries need proper attribution and citation to be credible and to comply with legal standards. You can prompt Claude to cite the source of each legal point it references, so legal professionals can review and verify the summary against the original text.
  </Accordion>

  <Accordion title="You want to streamline and expedite your legal research process">
    Claude can analyze large volumes of case law, statutes, and legal commentary to identify relevant precedents, extract key legal principles, and summarize complex arguments. This speeds up research and frees legal professionals to focus on higher-level analysis and strategy.
  </Accordion>
</AccordionGroup>
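
If citations matter for your use case, you can check them mechanically before a human review. The following minimal sketch assumes your prompt asks Claude to wrap each supporting passage in `<quote>` tags. The tag name, the `find_unsupported_quotes` helper, and the sample text are all hypothetical.

```python
import re


def normalize(text):
    # Collapse whitespace and ignore case so line wrapping doesn't cause mismatches
    return re.sub(r"\s+", " ", text).strip().lower()


def find_unsupported_quotes(summary, source_text):
    """Hypothetical helper: return quotes that don't appear in the source text."""
    # Assumption: the prompt asked for each citation inside <quote> tags
    quotes = re.findall(r"<quote>(.*?)</quote>", summary, flags=re.DOTALL)
    normalized_source = normalize(source_text)
    return [quote for quote in quotes if normalize(quote) not in normalized_source]


# Placeholder text for illustration only
source_text = "The Sublessee shall pay rent monthly. Pets are not permitted."
summary = """- Rent: due monthly <quote>The Sublessee shall pay rent monthly.</quote>
- Parking: included <quote>Two parking spaces are included.</quote>"""

print(find_unsupported_quotes(summary, source_text))
# ['Two parking spaces are included.']
```

A check like this only confirms that a quote exists in the document. A reviewer still needs to confirm that the quote supports the point it is attached to.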

### Determine the details you want the summarization to extract

There is no single correct summary for any given document. Without clear direction, Claude has to guess which details matter to you. For the best results, identify the specific information you want the summary to include.

For instance, when summarizing a sublease agreement, you might want to extract the following key points:

<CodeGroup exclude="shell">
  ```python Python
  details_to_extract = [
      "Parties involved (sublessor, sublessee, and original lessor)",
      "Property details (address, description, and permitted use)",
      "Term and rent (start date, end date, monthly rent, and security deposit)",
      "Responsibilities (utilities, maintenance, and repairs)",
      "Consent and notices (landlord's consent, and notice requirements)",
      "Special provisions (furniture, parking, and subletting restrictions)",
  ]
  ```

  ```typescript TypeScript
  const detailsToExtract = [
    "Parties involved (sublessor, sublessee, and original lessor)",
    "Property details (address, description, and permitted use)",
    "Term and rent (start date, end date, monthly rent, and security deposit)",
    "Responsibilities (utilities, maintenance, and repairs)",
    "Consent and notices (landlord's consent, and notice requirements)",
    "Special provisions (furniture, parking, and subletting restrictions)"
  ];
  ```

  ```csharp C#
  List<string> detailsToExtract =
  [
      "Parties involved (sublessor, sublessee, and original lessor)",
      "Property details (address, description, and permitted use)",
      "Term and rent (start date, end date, monthly rent, and security deposit)",
      "Responsibilities (utilities, maintenance, and repairs)",
      "Consent and notices (landlord's consent, and notice requirements)",
      "Special provisions (furniture, parking, and subletting restrictions)",
  ];
  ```

  ```go Go
  var detailsToExtract = []string{
  	"Parties involved (sublessor, sublessee, and original lessor)",
  	"Property details (address, description, and permitted use)",
  	"Term and rent (start date, end date, monthly rent, and security deposit)",
  	"Responsibilities (utilities, maintenance, and repairs)",
  	"Consent and notices (landlord's consent, and notice requirements)",
  	"Special provisions (furniture, parking, and subletting restrictions)",
  }
  ```

  ```java Java
  List<String> detailsToExtract = List.of(
      "Parties involved (sublessor, sublessee, and original lessor)",
      "Property details (address, description, and permitted use)",
      "Term and rent (start date, end date, monthly rent, and security deposit)",
      "Responsibilities (utilities, maintenance, and repairs)",
      "Consent and notices (landlord's consent, and notice requirements)",
      "Special provisions (furniture, parking, and subletting restrictions)");
  ```

  ```php PHP
  $detailsToExtract = [
      'Parties involved (sublessor, sublessee, and original lessor)',
      'Property details (address, description, and permitted use)',
      'Term and rent (start date, end date, monthly rent, and security deposit)',
      'Responsibilities (utilities, maintenance, and repairs)',
      "Consent and notices (landlord's consent, and notice requirements)",
      'Special provisions (furniture, parking, and subletting restrictions)',
  ];
  ```

  ```ruby Ruby
  details_to_extract = [
    "Parties involved (sublessor, sublessee, and original lessor)",
    "Property details (address, description, and permitted use)",
    "Term and rent (start date, end date, monthly rent, and security deposit)",
    "Responsibilities (utilities, maintenance, and repairs)",
    "Consent and notices (landlord's consent, and notice requirements)",
    "Special provisions (furniture, parking, and subletting restrictions)"
  ]
  ```

  ```rust Rust
  let details_to_extract = [
      "Parties involved (sublessor, sublessee, and original lessor)",
      "Property details (address, description, and permitted use)",
      "Term and rent (start date, end date, monthly rent, and security deposit)",
      "Responsibilities (utilities, maintenance, and repairs)",
      "Consent and notices (landlord's consent, and notice requirements)",
      "Special provisions (furniture, parking, and subletting restrictions)",
  ];
  ```
</CodeGroup>

### Establish success criteria

Summary quality is hard to evaluate. Unlike many other natural language processing tasks, summarization often lacks clear-cut, objective metrics, and different readers value different aspects of a summary. Consider the following criteria when you assess how well Claude summarizes legal documents.

<AccordionGroup>
  <Accordion title="Factual correctness">
    The summary should accurately represent the facts, legal concepts, and key points in the document.
  </Accordion>

  <Accordion title="Legal precision">
    Terminology and references to statutes, case law, or regulations must be correct and aligned with legal standards.
  </Accordion>

  <Accordion title="Conciseness">
    The summary should condense the legal document to its essential points without losing important details.
  </Accordion>

  <Accordion title="Consistency">
    When you summarize multiple documents, every summary should follow the same structure and approach.
  </Accordion>

  <Accordion title="Readability">
    The text should be clear and easy to understand. If your readers are not legal experts, the summary should avoid legal jargon that could confuse them.
  </Accordion>

  <Accordion title="Bias and fairness">
    The summary should present an unbiased and fair depiction of the legal arguments and positions.
  </Accordion>
</AccordionGroup>

See the guide on [establishing success criteria](https://platform.claude.com/docs/en/test-and-evaluate/develop-tests) for more information.
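
Most of these criteria need expert judgment, but you can approximate consistency and conciseness in code. The following sketch assumes each summary wraps its sections in tags named after the details you extract, such as `<parties involved>`. The `check_summary` helper and the sample text are hypothetical.

```python
def check_summary(summary, source_text, details_to_extract):
    """Hypothetical helper: report missing sections and the summary's relative length."""
    # Assumption: the tag name is the detail's label before the parenthesis
    expected = [detail.split(" (")[0].lower() for detail in details_to_extract]
    lowered = summary.lower()

    # Consistency: every expected section needs an opening and a closing tag
    missing = [
        name
        for name in expected
        if f"<{name}>" not in lowered or f"</{name}>" not in lowered
    ]

    # Conciseness: summary word count as a fraction of source word count
    length_ratio = len(summary.split()) / len(source_text.split())
    return {"missing_sections": missing, "length_ratio": length_ratio}


details_to_extract = [
    "Parties involved (sublessor, sublessee, and original lessor)",
    "Term and rent (start date, end date, monthly rent, and security deposit)",
]

# Placeholder text for illustration only
source_text = "word " * 1000
summary = "<parties involved>\n- Sublessor: Not specified\n</parties involved>"

print(check_summary(summary, source_text, details_to_extract))
# {'missing_sections': ['term and rent'], 'length_ratio': 0.008}
```

A low length ratio shows only that the summary is short, not that it kept the important details, so pair it with a review for factual correctness.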

***

## How to summarize legal documents using Claude

### Select the right Claude model

Legal summaries must be accurate, so start with Claude Opus 5.6. If the size or number of your documents makes cost a concern, try a smaller model such as Claude Haiku 5.5.

The following table estimates the cost to summarize 1,000 sublease agreements of 300,000 characters each. For Claude Opus 5.6, use the Claude Opus 5.5 column as a guide. The prices are the same, but token counts can differ.

| Estimate | Claude Opus 5.5 | Claude Haiku 5.5 |
| ----- | ----- | ----- |
| Input tokens per agreement | 108,000 | 108,000 |
| Output tokens per summary, including thinking | 6,200 | 3,100 |
| Price per million input tokens | $4.00 USD | $0.50 USD |
| Price per million output tokens | $20.00 USD | $2.50 USD |
| Input cost for 1,000 agreements | $432.00 USD | $54.00 USD |
| Output cost for 1,000 summaries | $124.00 USD | $7.75 USD |
| **Total cost** | **$556.00 USD** | **$61.75 USD** |

The token counts are based on running the example in the [Build a strong prompt](https://platform.claude.com/docs/en/about-claude/use-case-guides/legal-summarization#build-a-strong-prompt) section on this guide’s sample agreement. On both models in the table, that request used about 105,000 input tokens, or about 1 token per 2.8 characters. The table applies that rate to 300,000 characters.
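
The arithmetic behind the table can be sketched as follows. The token counts and prices come from the table, and `estimate_cost` is a hypothetical helper. Dividing 300,000 characters by 2.8 gives about 107,000 tokens, slightly below the table’s 108,000.

```python
def estimate_cost(documents, input_tokens, output_tokens, input_price, output_price):
    """Hypothetical helper: total cost in USD, with prices per million tokens."""
    input_cost = documents * input_tokens * input_price / 1_000_000
    output_cost = documents * output_tokens * output_price / 1_000_000
    return input_cost + output_cost


# Approximate input tokens for one 300,000-character agreement
print(round(300_000 / 2.8))  # 107143

# Totals for 1,000 agreements, using the values in the table
opus_total = estimate_cost(1_000, 108_000, 6_200, 4.00, 20.00)
haiku_total = estimate_cost(1_000, 108_000, 3_100, 0.50, 2.50)
print(f"${opus_total:.2f}")  # $556.00
print(f"${haiku_total:.2f}")  # $61.75
```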

The Claude Haiku 5.5 estimate uses its [long-prompt prices](https://platform.claude.com/docs/en/about-claude/pricing#long-context-pricing), because each prompt is over 100,000 tokens. At or under that length, you pay $0.10 USD per million input tokens and $0.50 USD per million output tokens. To see which prices apply to a document, use [token counting](https://platform.claude.com/docs/en/build-with-claude/token-counting) with the `claude-haiku-5-5` model.
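
As a minimal sketch, the choice between the two price tiers depends only on the prompt’s token count. The threshold and prices are the ones quoted in this section and can change, so check the pricing page before relying on them. The `haiku_prices` helper is hypothetical.

```python
# Assumption: threshold and prices as quoted in this guide
LONG_PROMPT_THRESHOLD = 100_000


def haiku_prices(prompt_tokens):
    """Hypothetical helper: (input, output) prices in USD per million tokens."""
    if prompt_tokens > LONG_PROMPT_THRESHOLD:
        return (0.50, 2.50)  # Long-prompt prices
    return (0.10, 0.50)  # Prices at or under the threshold


print(haiku_prices(100_000))  # (0.1, 0.5)
print(haiku_prices(108_000))  # (0.5, 2.5)
```

Because both rates are five times higher above the threshold, removing unneeded text from a document that is just over 100,000 tokens can lower its cost substantially.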

Output length varies by document and from run to run, so your cost might differ. To estimate it, summarize a few of your own documents. Multiply each response’s token counts by the model’s rates in [Pricing](https://platform.claude.com/docs/en/about-claude/pricing). Then, scale the average cost to your number of documents.
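
One way to do that calculation is sketched here. It assumes you recorded `response.usage.input_tokens` and `response.usage.output_tokens` for each trial request. The `project_cost` helper, the sample counts, and the document count are hypothetical, and the prices come from the Claude Opus 5.5 column of the table.

```python
def project_cost(samples, input_price, output_price, total_documents):
    """Hypothetical helper: scale the average sample cost to the full document set."""
    # Cost of each trial request, with prices in USD per million tokens
    costs = [
        (input_tokens * input_price + output_tokens * output_price) / 1_000_000
        for input_tokens, output_tokens in samples
    ]
    return sum(costs) / len(costs) * total_documents


# Placeholder (input_tokens, output_tokens) pairs; replace with your own usage data
samples = [(105_000, 6_000), (98_000, 5_000), (112_000, 7_000)]

projected = project_cost(samples, 4.00, 20.00, total_documents=500)
print(f"${projected:.2f}")  # $270.00
```

This sketch applies one price to every sample. For a model with long-prompt prices, look up the rate for each sample separately.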

### Transform documents into a format that Claude can process

Before you summarize documents, prepare your data by extracting the text from each PDF and cleaning it so that it’s ready for Claude to process.

The following example runs this process on a sample PDF:

<CodeGroup exclude="shell">
  <CodeGroupItem language="cURL">
    Extract the text from the PDF in code.
  </CodeGroupItem>

  <CodeGroupItem language="CLI">
    Extract the text from the PDF in code.
  </CodeGroupItem>

  ```python Python
  from io import BytesIO
  import re

  import pypdf
  import requests


  def get_llm_text(pdf_file):
      reader = pypdf.PdfReader(pdf_file)
      text = "\n".join([page.extract_text() for page in reader.pages])

      # Remove page numbers
      text = re.sub(r"\n\s*\d+\s*\n", "\n", text)

      # Remove extra whitespace
      text = re.sub(r"\s+", " ", text)

      return text


  # Create the full URL from the GitHub repository
  url = "https://raw.githubusercontent.com/anthropics/claude-cookbooks/main/capabilities/summarization/data/Sample Sublease Agreement.pdf"
  url = url.replace(" ", "%20")

  # Download the PDF file into memory
  response = requests.get(url)

  # Load the PDF from memory
  pdf_file = BytesIO(response.content)

  document_text = get_llm_text(pdf_file)
  print(document_text[:50000])
  ```

  ```typescript TypeScript
  import { PDFParse } from "pdf-parse";

  async function getLlmText(pdfData: Uint8Array): Promise<string> {
    const parser = new PDFParse({ data: pdfData });
    const result = await parser.getText();
    await parser.destroy();
    let text = result.pages.map((page) => page.text).join("\n");

    // Remove page numbers
    text = text.replace(/\n\s*\d+\s*\n/g, "\n");

    // Remove extra whitespace
    text = text.replace(/\s+/g, " ");

    return text;
  }

  // Download the sample sublease agreement from the Claude Cookbook's summarization recipe
  const response = await fetch(
    "https://raw.githubusercontent.com/anthropics/claude-cookbooks/main/capabilities/summarization/data/Sample%20Sublease%20Agreement.pdf"
  );
  const pdfData = new Uint8Array(await response.arrayBuffer());

  const documentText = await getLlmText(pdfData);
  console.log(documentText.slice(0, 50000));
  ```

  ```csharp C#
  using System.Text.RegularExpressions;
  using UglyToad.PdfPig;
  using UglyToad.PdfPig.DocumentLayoutAnalysis.TextExtractor;

  string GetLlmText(byte[] pdfData)
  {
      using var document = PdfDocument.Open(pdfData);
      var text = string.Join("\n", document.GetPages().Select(page => ContentOrderTextExtractor.GetText(page)));

      // Remove page numbers
      text = Regex.Replace(text, @"\n\s*\d+\s*\n", "\n");

      // Remove extra whitespace
      text = Regex.Replace(text, @"\s+", " ");

      return text;
  }

  // Download the sample sublease agreement from the Claude Cookbook's summarization recipe
  using var httpClient = new HttpClient();
  var pdfData = await httpClient.GetByteArrayAsync(
      "https://raw.githubusercontent.com/anthropics/claude-cookbooks/main/capabilities/summarization/data/Sample%20Sublease%20Agreement.pdf"
  );

  var documentText = GetLlmText(pdfData);
  Console.WriteLine(documentText[..Math.Min(50000, documentText.Length)]);
  ```

  ```go Go
  import (
  	"bytes"
  	"fmt"
  	"io"
  	"log"
  	"net/http"
  	"regexp"
  	"strings"

  	"github.com/ledongthuc/pdf"
  )

  // The text of the sample sublease agreement
  var documentText string

  func getLLMText(pdfData []byte) (string, error) {
  	reader, err := pdf.NewReader(bytes.NewReader(pdfData), int64(len(pdfData)))
  	if err != nil {
  		return "", err
  	}

  	var pages []string
  	for pageIndex := 1; pageIndex <= reader.NumPage(); pageIndex++ {
  		pageText, err := reader.Page(pageIndex).GetPlainText(nil)
  		if err != nil {
  			return "", err
  		}
  		pages = append(pages, pageText)
  	}
  	text := strings.Join(pages, "\n")

  	// Remove page numbers
  	text = regexp.MustCompile(`\n\s*\d+\s*\n`).ReplaceAllString(text, "\n")

  	// Remove extra whitespace
  	text = regexp.MustCompile(`\s+`).ReplaceAllString(text, " ")

  	return text, nil
  }

  // extractDocumentText downloads the sample sublease agreement and extracts its text.
  func extractDocumentText() {
  	// Download the sample sublease agreement from the Claude Cookbook's summarization recipe
  	response, err := http.Get("https://raw.githubusercontent.com/anthropics/claude-cookbooks/main/capabilities/summarization/data/Sample%20Sublease%20Agreement.pdf")
  	if err != nil {
  		log.Fatal(err)
  	}
  	defer response.Body.Close()

  	pdfData, err := io.ReadAll(response.Body)
  	if err != nil {
  		log.Fatal(err)
  	}

  	documentText, err = getLLMText(pdfData)
  	if err != nil {
  		log.Fatal(err)
  	}
  	fmt.Println(documentText[:min(50000, len(documentText))])
  }
  ```

  ```java Java
  import java.io.IOException;
  import java.net.URI;
  import java.net.http.HttpClient;
  import java.net.http.HttpRequest;
  import java.net.http.HttpResponse;
  import org.apache.pdfbox.Loader;
  import org.apache.pdfbox.pdmodel.PDDocument;
  import org.apache.pdfbox.text.PDFTextStripper;

  // The text of the sample sublease agreement
  String documentText;

  String getLlmText(byte[] pdfData) throws IOException {
      try (PDDocument document = Loader.loadPDF(pdfData)) {
          String text = new PDFTextStripper().getText(document);

          // Remove page numbers
          text = text.replaceAll("\\n\\s*\\d+\\s*\\n", "\n");

          // Remove extra whitespace
          return text.replaceAll("\\s+", " ");
      }
  }

  void extractDocumentText() throws IOException, InterruptedException {
      // Download the sample sublease agreement from the Claude Cookbook's summarization recipe
      HttpRequest request = HttpRequest.newBuilder(URI.create(
              "https://raw.githubusercontent.com/anthropics/claude-cookbooks/main/capabilities/summarization/data/Sample%20Sublease%20Agreement.pdf"))
          .build();
      byte[] pdfData;
      try (HttpClient httpClient = HttpClient.newHttpClient()) {
          pdfData = httpClient.send(request, HttpResponse.BodyHandlers.ofByteArray()).body();
      }

      documentText = getLlmText(pdfData);
      IO.println(documentText.substring(0, Math.min(50000, documentText.length())));
  }
  ```

  ```php PHP
  use Smalot\PdfParser\Parser;

  $getLlmText = function (string $pdfData): string {
      $document = (new Parser())->parseContent($pdfData);
      $text = implode("\n", array_map(fn ($page) => $page->getText(), $document->getPages()));

      // Remove page numbers
      $text = preg_replace('/\n\s*\d+\s*\n/', "\n", $text);

      // Remove extra whitespace
      return preg_replace('/\s+/', ' ', $text);
  };

  // Download the sample sublease agreement from the Claude Cookbook's summarization recipe
  $pdfData = file_get_contents(
      'https://raw.githubusercontent.com/anthropics/claude-cookbooks/main/capabilities/summarization/data/Sample%20Sublease%20Agreement.pdf'
  );

  $documentText = $getLlmText($pdfData);
  echo substr($documentText, 0, 50000) . "\n";
  ```

  ```ruby Ruby
  require "net/http"
  require "pdf-reader"
  require "stringio"

  def get_llm_text(pdf_data)
    reader = PDF::Reader.new(StringIO.new(pdf_data))
    text = reader.pages.map(&:text).join("\n")

    # Remove page numbers
    text = text.gsub(/\n\s*\d+\s*\n/, "\n")

    # Remove extra whitespace
    text.gsub(/\s+/, " ")
  end

  # Download the sample sublease agreement from the Claude Cookbook's summarization recipe
  pdf_data = Net::HTTP.get(
    URI("https://raw.githubusercontent.com/anthropics/claude-cookbooks/main/capabilities/summarization/data/Sample%20Sublease%20Agreement.pdf")
  )

  document_text = get_llm_text(pdf_data)
  puts document_text[0, 50_000]
  ```

  ```rust Rust
  use regex::Regex;

  fn get_llm_text(pdf_data: &[u8]) -> anyhow::Result<String> {
      let text = pdf_extract::extract_text_from_mem(pdf_data)?;

      // Remove page numbers
      let text = Regex::new(r"\n\s*\d+\s*\n")?.replace_all(&text, "\n");

      // Remove extra whitespace
      let text = Regex::new(r"\s+")?.replace_all(&text, " ");

      Ok(text.into_owned())
  }

  async fn download_document() -> anyhow::Result<String> {
      // Download the PDF file into memory
      let url = "https://raw.githubusercontent.com/anthropics/claude-cookbooks/main/capabilities/summarization/data/Sample%20Sublease%20Agreement.pdf";
      let pdf_data = reqwest::get(url).await?.bytes().await?;

      let document_text = get_llm_text(&pdf_data)?;
      println!("{document_text:.50000}");
      Ok(document_text)
  }
  ```
</CodeGroup>

In this example, you first download a PDF of the sample sublease agreement used in the Claude Cookbook’s [summarization recipe](https://platform.claude.com/cookbook/capabilities-summarization-guide). The sample comes from a publicly available sublease agreement on the [sec.gov website](https://www.sec.gov/Archives/edgar/data/1045425/000119312507044370/dex1032.htm).

The example extracts the text of the PDF with a library for each language: `pypdf` (Python), `pdf-parse` (TypeScript), `PdfPig` (C#), `github.com/ledongthuc/pdf` (Go), `org.apache.pdfbox:pdfbox` (Java), `smalot/pdfparser` (PHP), `pdf-reader` (Ruby), or `pdf-extract` (Rust). It then cleans the text by removing page numbers and extra whitespace.
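
The order of the two cleaning steps matters, because the page-number pattern relies on line breaks that the whitespace step removes. This small sketch applies the same two regular expressions in both orders. The helper names and the sample text are hypothetical.

```python
import re


def remove_page_numbers(text):
    # Hypothetical helper: drop any line that contains only digits
    return re.sub(r"\n\s*\d+\s*\n", "\n", text)


def collapse_whitespace(text):
    # Hypothetical helper: replace each run of whitespace, including newlines, with one space
    return re.sub(r"\s+", " ", text)


# Placeholder text with a page number ("3") on its own line
raw = "The term is 12 months.\n 3 \nRent is due monthly."

correct_order = collapse_whitespace(remove_page_numbers(raw))
wrong_order = remove_page_numbers(collapse_whitespace(raw))

print(correct_order)  # The term is 12 months. Rent is due monthly.
print(wrong_order)  # The term is 12 months. 3 Rent is due monthly.
```

The pattern removes any number that sits alone on a line, including a value extracted from a table cell. Spot-check the cleaned text for documents with rent schedules or similar tables.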

### Build a strong prompt

Claude can adapt to various summarization styles. You can adjust the prompt to make Claude more or less verbose, use more or less technical terminology, or summarize the document at a higher or lower level of detail.
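
For example, you might keep these style choices as reusable instructions and combine them per request. In this minimal sketch, the option names, the instruction wording, and the `build_style_instructions` helper are all hypothetical, so test the wording on your own documents.

```python
# Hypothetical instruction wording for each style option
LENGTH = {
    "brief": "Limit each section to the most important points.",
    "detailed": "Include every relevant term, date, and amount.",
}
AUDIENCE = {
    "lawyer": "Use precise legal terminology.",
    "layperson": "Use plain language and explain any legal terms.",
}


def build_style_instructions(length, audience):
    """Hypothetical helper: join the chosen instructions for use in a prompt."""
    return f"{LENGTH[length]} {AUDIENCE[audience]}"


print(build_style_instructions("brief", "lawyer"))
# Limit each section to the most important points. Use precise legal terminology.
```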

The following example builds a prompt that directs Claude to use a consistent structure for every sublease agreement it summarizes:

<CodeGroup exclude="shell">
  <CodeGroupItem language="cURL">
    This workflow needs more logic than a single shell command. Use the Anthropic SDK to run it.
  </CodeGroupItem>

  <CodeGroupItem language="CLI">
    This workflow needs more logic than a single shell command. Use the Anthropic SDK to run it.
  </CodeGroupItem>

  ```python Python
  import anthropic

  # Initialize the Anthropic client
  client = anthropic.Anthropic()


  def summarize_document(
      text, details_to_extract, model="claude-opus-5-6", max_tokens=16000
  ):
      # Format the details to extract to be placed within the prompt's context
      details_to_extract_str = "\n".join(details_to_extract)

      # Prompt the model to summarize the sublease agreement
      prompt = f"""Summarize the following sublease agreement. Focus on these key aspects:

      {details_to_extract_str}

      Provide the summary in bullet points nested within the XML header for each section. For example:

      <parties involved>
      - Sublessor: [Name]
      // Add more details as needed
      </parties involved>

      If any information is not explicitly stated in the document, note it as "Not specified". Do not preamble.

      Sublease agreement text:
      {text}
      """

      response = client.messages.create(
          model=model,
          max_tokens=max_tokens,
          system="You are a legal analyst specializing in real estate law, known for highly accurate and detailed summaries of sublease agreements.",
          messages=[
              {"role": "user", "content": prompt},
          ],
      )

      return next(block.text for block in response.content if block.type == "text")


  sublease_summary = summarize_document(document_text, details_to_extract)
  print(sublease_summary)
  ```

  ```typescript TypeScript
  import Anthropic from "@anthropic-ai/sdk";

  // Initialize the Anthropic client
  const client = new Anthropic();

  async function summarizeDocument(
    text: string,
    detailsToExtract: string[],
    model: Anthropic.Model = "claude-opus-5-6",
    maxTokens = 16000
  ): Promise<string> {
    // Format the details to extract to be placed within the prompt's context
    const detailsToExtractStr = detailsToExtract.join("\n");

    // Prompt the model to summarize the sublease agreement
    const prompt = `Summarize the following sublease agreement. Focus on these key aspects:

      ${detailsToExtractStr}

      Provide the summary in bullet points nested within the XML header for each section. For example:

      <parties involved>
      - Sublessor: [Name]
      // Add more details as needed
      </parties involved>

      If any information is not explicitly stated in the document, note it as "Not specified". Do not preamble.

      Sublease agreement text:
      ${text}
      `;

    const response = await client.messages.create({
      model,
      max_tokens: maxTokens,
      system:
        "You are a legal analyst specializing in real estate law, known for highly accurate and detailed summaries of sublease agreements.",
      messages: [{ role: "user", content: prompt }]
    });

    const textBlock = response.content.find((block) => block.type === "text");
    if (!textBlock) {
      throw new Error("Expected a text block in the response");
    }
    return textBlock.text;
  }

  const subleaseSummary = await summarizeDocument(documentText, detailsToExtract);
  console.log(subleaseSummary);
  ```

  ```csharp C#
  using Anthropic;
  using Anthropic.Models.Messages;

  // Initialize the Anthropic client
  var client = new AnthropicClient();

  async Task<string> SummarizeDocument(
      string text,
      IReadOnlyList<string> detailsToExtract,
      Model model = Model.ClaudeOpus5_6,
      long maxTokens = 16000
  )
  {
      // Format the details to extract to be placed within the prompt's context
      var detailsToExtractStr = string.Join("\n", detailsToExtract);

      // Prompt the model to summarize the sublease agreement
      var prompt = $"""
          Summarize the following sublease agreement. Focus on these key aspects:

              {detailsToExtractStr}

              Provide the summary in bullet points nested within the XML header for each section. For example:

              <parties involved>
              - Sublessor: [Name]
              // Add more details as needed
              </parties involved>

              If any information is not explicitly stated in the document, note it as "Not specified". Do not preamble.

              Sublease agreement text:
              {text}
          """;

      var response = await client.Messages.Create(
          new()
          {
              Model = model,
              MaxTokens = maxTokens,
              System = "You are a legal analyst specializing in real estate law, known for highly accurate and detailed summaries of sublease agreements.",
              Messages = [new UserMessageParam { Content = prompt }],
          }
      );

      foreach (var block in response.Content)
      {
          if (block.TryPickText(out var textBlock))
          {
              return textBlock.Text;
          }
      }
      throw new InvalidOperationException("Expected a text block in the response.");
  }

  var subleaseSummary = await SummarizeDocument(documentText, detailsToExtract);
  Console.WriteLine(subleaseSummary);
  ```

  ```go Go
  import (
  	"context"
  	"fmt"
  	"log"
  	"strings"

  	"github.com/anthropics/anthropic-sdk-go/v2"
  )

  // Initialize the Anthropic client
  var client = anthropic.NewClient()

  func summarizeDocument(text string, detailsToExtract []string, model anthropic.Model, maxTokens int64) string {
  	// Format the details to extract to be placed within the prompt's context
  	detailsToExtractStr := strings.Join(detailsToExtract, "\n")

  	// Prompt the model to summarize the sublease agreement
  	prompt := fmt.Sprintf(`Summarize the following sublease agreement. Focus on these key aspects:

      %s

      Provide the summary in bullet points nested within the XML header for each section. For example:

      <parties involved>
      - Sublessor: [Name]
      // Add more details as needed
      </parties involved>

      If any information is not explicitly stated in the document, note it as "Not specified". Do not preamble.

      Sublease agreement text:
      %s
      `, detailsToExtractStr, text)

  	response, err := client.Messages.New(context.Background(), anthropic.MessageNewParams{
  		Model:     model,
  		MaxTokens: maxTokens,
  		System: []anthropic.TextBlockParam{
  			{Text: "You are a legal analyst specializing in real estate law, known for highly accurate and detailed summaries of sublease agreements."},
  		},
  		Messages: []anthropic.MessageParam{
  			anthropic.NewUserMessage(anthropic.NewTextBlock(prompt)),
  		},
  	})
  	if err != nil {
  		log.Fatal(err)
  	}

  	for _, block := range response.Content {
  		if textBlock, ok := block.AsAny().(anthropic.TextBlock); ok {
  			return textBlock.Text
  		}
  	}
  	panic("expected a text block in the response")
  }

  // printSubleaseSummary summarizes the sublease agreement and prints the summary.
  func printSubleaseSummary() {
  	subleaseSummary := summarizeDocument(documentText, detailsToExtract, anthropic.ModelClaudeOpus5_6, 16000)
  	fmt.Println(subleaseSummary)
  }
  ```

  ```java Java
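  import com.anthropic.client.AnthropicClient;
  import com.anthropic.client.okhttp.AnthropicOkHttpClient;
  import com.anthropic.models.messages.Message;
  import com.anthropic.models.messages.MessageCreateParams;
  import com.anthropic.models.messages.Model;
  import java.util.List;

  // Initialize the Anthropic client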
  AnthropicClient client = AnthropicOkHttpClient.fromEnv();

  String summarizeDocument(String text, List<String> detailsToExtract, Model model, long maxTokens) {
      // Format the details to extract to be placed within the prompt's context
      String detailsToExtractStr = String.join("\n", detailsToExtract);

      // Prompt the model to summarize the sublease agreement
      String prompt = """
          Summarize the following sublease agreement. Focus on these key aspects:

              %s

              Provide the summary in bullet points nested within the XML header for each section. For example:

              <parties involved>
              - Sublessor: [Name]
              // Add more details as needed
              </parties involved>

              If any information is not explicitly stated in the document, note it as "Not specified". Do not preamble.

              Sublease agreement text:
              %s
          """
          .formatted(detailsToExtractStr, text);

      Message response = client.messages().create(MessageCreateParams.builder()
          .model(model)
          .maxTokens(maxTokens)
          .system("You are a legal analyst specializing in real estate law, known for highly accurate and detailed summaries of sublease agreements.")
          .addUserMessage(prompt)
          .build());

      return response.content().stream()
          .flatMap(block -> block.text().stream())
          .findFirst()
          .orElseThrow()
          .text();
  }

  void printSubleaseSummary() {
      String subleaseSummary = summarizeDocument(
          documentText, detailsToExtract, Model.CLAUDE_OPUS_5_6, 16000);
      IO.println(subleaseSummary);
  }
  ```

  ```php PHP
  use Anthropic\Client;
  use Anthropic\Messages\Model;

  // Initialize the Anthropic client
  $client = new Client();

  $summarizeDocument = function (
      string $text,
      array $detailsToExtract,
      Model $model = Model::CLAUDE_OPUS_5_6,
      int $maxTokens = 16000,
  ) use ($client): string {
      // Format the details to extract to be placed within the prompt's context
      $detailsToExtractStr = implode("\n", $detailsToExtract);

      // Prompt the model to summarize the sublease agreement
      $prompt = <<<PROMPT
          Summarize the following sublease agreement. Focus on these key aspects:

              {$detailsToExtractStr}

              Provide the summary in bullet points nested within the XML header for each section. For example:

              <parties involved>
              - Sublessor: [Name]
              // Add more details as needed
              </parties involved>

              If any information is not explicitly stated in the document, note it as "Not specified". Do not preamble.

              Sublease agreement text:
              {$text}
          PROMPT;

      $response = $client->messages->create(
          model: $model,
          maxTokens: $maxTokens,
          system: 'You are a legal analyst specializing in real estate law, known for highly accurate and detailed summaries of sublease agreements.',
          messages: [['role' => 'user', 'content' => $prompt]],
      );

      $textBlock = array_find($response->content, fn ($block) => $block instanceof \Anthropic\Messages\TextBlock)
          ?? throw new \RuntimeException('Expected a text block in the response.');

      return $textBlock->text;
  };

  $subleaseSummary = $summarizeDocument($documentText, $detailsToExtract);
  echo $subleaseSummary . "\n";
  ```

  ```ruby Ruby
  require "anthropic"

  # Initialize the Anthropic client
  CLIENT = Anthropic::Client.new

  def summarize_document(text, details_to_extract, model: Anthropic::Model::CLAUDE_OPUS_5_6, max_tokens: 16_000)
    # Format the details to extract to be placed within the prompt's context
    details_to_extract_str = details_to_extract.join("\n")

    # Prompt the model to summarize the sublease agreement
    prompt = <<~PROMPT
      Summarize the following sublease agreement. Focus on these key aspects:

          #{details_to_extract_str}

          Provide the summary in bullet points nested within the XML header for each section. For example:

          <parties involved>
          - Sublessor: [Name]
          // Add more details as needed
          </parties involved>

          If any information is not explicitly stated in the document, note it as "Not specified". Do not preamble.

          Sublease agreement text:
          #{text}
    PROMPT

    response = CLIENT.messages.create(
      model:,
      max_tokens:,
      system_: "You are a legal analyst specializing in real estate law, known for highly accurate and detailed summaries of sublease agreements.",
      messages: [{role: :user, content: prompt}]
    )

    response.content.find { |block| block.is_a?(Anthropic::Models::TextBlock) }.text
  end

  sublease_summary = summarize_document(document_text, details_to_extract)
  puts sublease_summary
  ```

  ```rust Rust
  async fn summarize_document(
      client: &Client,
      text: &str,
      details_to_extract: &[&str],
  ) -> anthropic::Result<String> {
      // Format the details to extract to be placed within the prompt's context
      let details_to_extract_str = details_to_extract.join("\n");

      // Prompt the model to summarize the sublease agreement
      let prompt = format!(
          r#"Summarize the following sublease agreement. Focus on these key aspects:

  {details_to_extract_str}

  Provide the summary in bullet points nested within the XML header for each section. For example:

  <parties involved>
  - Sublessor: [Name]
  // Add more details as needed
  </parties involved>

  If any information is not explicitly stated in the document, note it as "Not specified". Do not preamble.

  Sublease agreement text:
  {text}"#
      );

      let system = "You are a legal analyst specializing in real estate law, known for highly \
                    accurate and detailed summaries of sublease agreements.";
      let question = MessageParam::user(prompt);
      let params = MessageCreateParams::builder()
          .model(Model::ClaudeOpus5_6)
          .max_tokens(16_000)
          .messages([question])
          .system(system)
          .build();
      Ok(client.messages().create(params).await?.text())
  }

  async fn print_summary(document_text: &str, details_to_extract: &[&str]) -> anthropic::Result<()> {
      // Initialize the Anthropic client
      let client = Client::from_env()?;

      let sublease_summary = summarize_document(&client, document_text, details_to_extract).await?;
      println!("{sublease_summary}");
      Ok(())
  }
  ```
</CodeGroup>

This code implements a `summarize_document()` (typescript, go, java: `summarizeDocument()`; php: `$summarizeDocument()`; csharp: `SummarizeDocument()`) function that uses Claude to summarize a sublease agreement. The function takes the document text and a list of details to extract. The example calls it with the `document_text` (typescript, go, java, csharp: `documentText`; php: `$documentText`) and `details_to_extract` (typescript, go, java, csharp: `detailsToExtract`; php: `$detailsToExtract`) variables defined in the previous code snippets.

The function builds a prompt that contains the document to summarize, the details to extract, and instructions for formatting the summary. The prompt tells Claude to nest the summary of each detail within its own XML-style tags and to mark missing information as "Not specified".

Because Claude returns each section of the summary within tags, you can parse the sections out in a post-processing step. Every summary then follows the same structure, which you can adapt to your use case.
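
The following minimal sketch shows one way to do that post-processing, assuming Claude follows the tag and bullet format from the prompt. The `parse_summary_sections` helper and the sample summary are hypothetical.

```python Python
import re

# Matches <name>...</name> pairs; \1 requires the closing tag to repeat the opening name
SECTION_PATTERN = re.compile(r"<([^<>/]+)>(.*?)</\1>", re.DOTALL)


def parse_summary_sections(summary):
    """Hypothetical helper: map each tag name to the bullet points inside it."""
    sections = {}
    for name, body in SECTION_PATTERN.findall(summary):
        lines = (line.strip() for line in body.splitlines())
        # Assumption: bullets start with "- ", as in the prompt's example
        sections[name.strip()] = [line[2:] for line in lines if line.startswith("- ")]
    return sections


# Made-up model output for illustration
sample_summary = """
<parties involved>
- Sublessor: Example Holdings LLC
- Sublessee: Not specified
</parties involved>

<rent>
- Monthly rent: Not specified
</rent>
"""

print(parse_summary_sections(sample_summary))
```

The sketch uses a regular expression rather than an XML parser because tag names that contain spaces, such as `<parties involved>`, are not valid XML. It also flattens any nested bullets into a single list per section.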

### Evaluate your prompt

Prompts often need testing and optimization before they are production ready. To determine whether your solution is ready, evaluate the quality of your summaries with a systematic process that combines quantitative and qualitative methods. A [strong empirical evaluation](https://platform.claude.com/docs/en/test-and-evaluate/develop-tests#build-evaluations) based on your success criteria lets you measure whether a prompt change actually improves results. Here are some metrics you might want to include in your evaluation:

<AccordionGroup>
  <Accordion title="ROUGE scores">
    ROUGE measures the word and n-gram overlap between the generated summary and an expert-created reference summary. It focuses primarily on recall (how much of the reference appears in the generated summary), which makes it useful for evaluating content coverage.
  </Accordion>

  <Accordion title="BLEU scores">
    BLEU was developed for machine translation but can be adapted for summarization. It measures the precision of n-gram matches between the generated summary and the reference summaries, with a penalty for outputs that are too short. A higher score indicates that the generated summary uses phrases and terminology similar to those in the reference.
  </Accordion>

  <Accordion title="Contextual embedding similarity">
    This metric converts the generated and reference summaries into vector representations (embeddings) and then compares them, often using cosine similarity. A higher score indicates that the generated summary captures the meaning of the reference summary, even if the wording differs.
  </Accordion>

  <Accordion title="LLM-based grading">
    This method uses an LLM such as Claude to grade generated summaries against a scoring rubric. You can tailor the rubric to your needs, assessing factors such as accuracy, completeness, and coherence. For implementation guidance, see [Tips for LLM-based grading](https://platform.claude.com/docs/en/test-and-evaluate/develop-tests#tips-for-llm-based-grading).
  </Accordion>

  <Accordion title="Human evaluation">
    In addition to creating the reference summaries, legal experts can evaluate the quality of the generated summaries directly. Because expert review is expensive and time-consuming at scale, it is often applied to a small sample of summaries as a validation check before deploying to production.
  </Accordion>
</AccordionGroup>
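
To make the automated metrics concrete, here is a simplified sketch of the core calculations: ROUGE-N recall, the clipped n-gram precision that BLEU builds on, and cosine similarity. The function names, the word-level tokenizer, and the sample inputs are assumptions for illustration. Full BLEU also combines several n-gram sizes and applies a brevity penalty, which this sketch omits.

```python Python
import math
import re
from collections import Counter


def count_ngrams(text, n):
    # Assumption: lowercase word tokens are adequate for this sketch
    tokens = re.findall(r"\w+", text.lower())
    return Counter(tuple(tokens[i : i + n]) for i in range(len(tokens) - n + 1))


def rouge_n_recall(generated, reference, n=1):
    """Share of the reference's n-grams that also appear in the generated summary."""
    reference_counts = count_ngrams(reference, n)
    # Counter intersection keeps the smaller count of each shared n-gram
    overlap = count_ngrams(generated, n) & reference_counts
    return sum(overlap.values()) / max(sum(reference_counts.values()), 1)


def clipped_ngram_precision(generated, reference, n=1):
    """Share of the generated summary's n-grams that also appear in the reference."""
    generated_counts = count_ngrams(generated, n)
    overlap = generated_counts & count_ngrams(reference, n)
    return sum(overlap.values()) / max(sum(generated_counts.values()), 1)


def cosine_similarity(a, b):
    """Cosine of the angle between two equal-length embedding vectors."""
    dot = sum(x * y for x, y in zip(a, b))
    norm = math.sqrt(sum(x * x for x in a)) * math.sqrt(sum(y * y for y in b))
    return dot / norm if norm else 0.0


# Made-up inputs; real embeddings would come from an embedding model
reference = "The sublessee pays rent monthly"
generated = "The sublessee pays rent"
print(rouge_n_recall(generated, reference))  # 0.8
print(clipped_ngram_precision(generated, reference))  # 1.0
print(cosine_similarity([1.0, 0.0], [1.0, 1.0]))
```

The sample summary scores perfect precision but lower recall because it drops "monthly", which is why recall and precision are worth tracking together.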
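
LLM-based grading can be sketched as a rubric prompt plus a parser for the scores. In this example, `grade_summary`, the 1 to 5 scale, and the `ask_model` callable (a function that sends a prompt to Claude and returns the text reply) are all assumptions, and a stub stands in for the real API call.

```python Python
import re

CRITERIA = ["accuracy", "completeness", "coherence"]


def grade_summary(document, summary, ask_model):
    """Hypothetical grader: return a 1-5 score for each rubric criterion."""
    score_format = "\n".join(f"<{name}>N</{name}>" for name in CRITERIA)
    prompt = (
        "Grade the summary against the document on a scale of 1 (poor) to 5 (excellent).\n"
        f"Explain your reasoning, then report scores in this format:\n{score_format}\n\n"
        f"<document>\n{document}\n</document>\n\n<summary>\n{summary}\n</summary>"
    )
    reply = ask_model(prompt)

    scores = {}
    for name in CRITERIA:
        match = re.search(rf"<{name}>\s*([1-5])\s*</{name}>", reply)
        if match is None:
            # Fail loudly so malformed grades do not skew the evaluation
            raise ValueError(f"Missing or invalid score for {name}")
        scores[name] = int(match.group(1))
    return scores


def stub_model(prompt):
    # Stand-in for a Claude API call; always returns the same made-up grades
    return "<accuracy>5</accuracy><completeness>3</completeness><coherence>4</coherence>"


print(grade_summary("Sample lease text", "Sample summary", stub_model))
```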

### Deploy your prompt

Here are some additional considerations to keep in mind as you deploy your solution to production.

1. **Manage liability risk:** Errors in summaries could expose your organization or clients to legal liability, so understand those implications before you deploy. Provide disclaimers or legal notices clarifying that the summaries are generated by AI and should be reviewed by legal professionals.

2. **Handle diverse document types:** This guide covers extracting text from PDFs, but production documents might arrive in other formats, such as Word documents and text files. Ensure your data extraction pipeline can convert every file format you expect to receive.

3. **Parallelize API calls to Claude:** Claude might take up to a minute to summarize a long document. For large collections, consider sending API calls in parallel so that the summaries finish in a reasonable timeframe. Refer to Anthropic’s [rate limits](https://platform.claude.com/docs/en/api/rate-limits#rate-limits) to determine how many API calls you can run in parallel.
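
One possible way to handle diverse document types is to route each file to an extractor based on its extension. The `EXTRACTORS` registry and both functions below are hypothetical, and only plain text is wired up; you would register your own PDF and Word extractors in the same way.

```python Python
import tempfile
from pathlib import Path


def extract_plain_text(path):
    # Assumption: text files are UTF-8 encoded
    return path.read_text(encoding="utf-8")


# Hypothetical registry: add entries such as ".pdf" or ".docx" for your own extractors
EXTRACTORS = {".txt": extract_plain_text}


def extract_text(path):
    """Return the text of a file, or raise if its format is not registered."""
    path = Path(path)
    extractor = EXTRACTORS.get(path.suffix.lower())
    if extractor is None:
        raise ValueError(f"Unsupported file format: {path.suffix}")
    return extractor(path)


# Write a temporary sample file and read it back through the registry
with tempfile.TemporaryDirectory() as folder:
    sample = Path(folder) / "sublease.txt"
    sample.write_text("Sample sublease text", encoding="utf-8")
    extracted = extract_text(sample)

print(extracted)  # Sample sublease text
```

Raising an error on unknown formats keeps unreadable files from being summarized as empty or garbled text.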
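
Parallel calls can be sketched with a thread pool that caps the number of requests in flight. The `summarize_many` helper, the default of four workers, and the stub summarizer are assumptions for illustration.

```python Python
from concurrent.futures import ThreadPoolExecutor, as_completed


def summarize_many(documents, summarize, max_workers=4):
    """Hypothetical helper: summarize {id: text} concurrently.

    Returns (summaries, failures), both keyed by document ID.
    """
    summaries, failures = {}, {}
    # Assumption: tune max_workers to stay within your rate limits
    with ThreadPoolExecutor(max_workers=max_workers) as executor:
        futures = {
            executor.submit(summarize, text): doc_id
            for doc_id, text in documents.items()
        }
        for future in as_completed(futures):
            doc_id = futures[future]
            try:
                summaries[doc_id] = future.result()
            except Exception as error:
                # Record the failure so one bad document does not stop the batch
                failures[doc_id] = error
    return summaries, failures


def stub_summarize(text):
    # Stand-in for a Claude API call
    if not text:
        raise ValueError("Empty document")
    return f"Summary of: {text}"


summaries, failures = summarize_many({"a": "Lease A", "b": ""}, stub_summarize)
print(summaries, list(failures))
```

In practice, you could pass `lambda text: summarize_document(text, details_to_extract)` as the summarizer. A worker cap limits concurrency but not requests or tokens per minute, so you might still need to retry documents that fail on rate limits.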

***

## Improve performance

In complex scenarios, standard [prompt engineering techniques](https://platform.claude.com/docs/en/build-with-claude/prompt-engineering/overview) might not be enough. Here are some advanced strategies to improve performance further:

### Perform meta-summarization to summarize long documents

Legal summarization often involves long documents, or many related documents at once, whose combined length exceeds Claude’s context window. To handle this, you can use a chunking method known as meta-summarization: break the documents into smaller chunks, summarize each chunk separately, and then combine the chunk summaries into a meta-summary of the entire document.

Here’s an example of how to perform meta-summarization:

<CodeGroup exclude="shell">
  <CodeGroupItem language="cURL">
    This workflow needs more logic than a single shell command. Use the Anthropic SDK to run it.
  </CodeGroupItem>

  <CodeGroupItem language="CLI">
    This workflow needs more logic than a single shell command. Use the Anthropic SDK to run it.
  </CodeGroupItem>

  ```python Python
  # Split the text into consecutive chunks of at most chunk_size characters
  def chunk_text(text, chunk_size=20000):
      return [text[i : i + chunk_size] for i in range(0, len(text), chunk_size)]


  def summarize_long_document(
      text, details_to_extract, model="claude-opus-5-6", max_tokens=16000
  ):
      # Format the details to extract to be placed within the prompt's context
      details_to_extract_str = "\n".join(details_to_extract)

      # Iterate over chunks and summarize each one
      chunk_summaries = [
          summarize_document(
              chunk, details_to_extract, model=model, max_tokens=max_tokens
          )
          for chunk in chunk_text(text)
      ]

      final_summary_prompt = f"""

      You are looking at the chunked summaries of multiple documents that are all related.
      Combine the following summaries of the document from different truthful sources into a coherent overall summary:

      <chunked_summaries>
      {"".join(chunk_summaries)}
      </chunked_summaries>

      Focus on these key aspects:
      {details_to_extract_str}

      Provide the summary in bullet points nested within the XML header for each section. For example:

      <parties involved>
      - Sublessor: [Name]
      // Add more details as needed
      </parties involved>

      If any information is not explicitly stated in the document, note it as "Not specified". Do not preamble.
      """

      response = client.messages.create(
          model=model,
          max_tokens=max_tokens,
          system="You are a legal expert that summarizes notes on one document.",
          messages=[
              {"role": "user", "content": final_summary_prompt},
          ],
      )

      return next(block.text for block in response.content if block.type == "text")


  long_summary = summarize_long_document(document_text, details_to_extract)
  print(long_summary)
  ```

  ```typescript TypeScript
  // Split the text into consecutive chunks of at most chunkSize characters
  function chunkText(text: string, chunkSize = 20000): string[] {
    return Array.from({ length: Math.ceil(text.length / chunkSize) }, (_, index) =>
      text.slice(index * chunkSize, (index + 1) * chunkSize)
    );
  }

  async function summarizeLongDocument(
    text: string,
    detailsToExtract: string[],
    model: Anthropic.Model = "claude-opus-5-6",
    maxTokens = 16000
  ): Promise<string> {
    // Format the details to extract to be placed within the prompt's context
    const detailsToExtractStr = detailsToExtract.join("\n");

    // Iterate over chunks and summarize each one
    const chunkSummaries: string[] = [];
    for (const chunk of chunkText(text)) {
      chunkSummaries.push(await summarizeDocument(chunk, detailsToExtract, model, maxTokens));
    }

    const finalSummaryPrompt = `

      You are looking at the chunked summaries of multiple documents that are all related.
      Combine the following summaries of the document from different truthful sources into a coherent overall summary:

      <chunked_summaries>
      ${chunkSummaries.join("")}
      </chunked_summaries>

      Focus on these key aspects:
      ${detailsToExtractStr}

      Provide the summary in bullet points nested within the XML header for each section. For example:

      <parties involved>
      - Sublessor: [Name]
      // Add more details as needed
      </parties involved>

      If any information is not explicitly stated in the document, note it as "Not specified". Do not preamble.
      `;

    const response = await client.messages.create({
      model,
      max_tokens: maxTokens,
      system: "You are a legal expert that summarizes notes on one document.",
      messages: [{ role: "user", content: finalSummaryPrompt }]
    });

    const textBlock = response.content.find((block) => block.type === "text");
    if (!textBlock) {
      throw new Error("Expected a text block in the response");
    }
    return textBlock.text;
  }

  const longSummary = await summarizeLongDocument(documentText, detailsToExtract);
  console.log(longSummary);
  ```

  ```csharp C#
  // Split the text into consecutive chunks of at most chunkSize characters
  IEnumerable<string> ChunkText(string text, int chunkSize = 20000) =>
      text.Chunk(chunkSize).Select(chars => new string(chars));

  async Task<string> SummarizeLongDocument(
      string text,
      IReadOnlyList<string> detailsToExtract,
      Model model = Model.ClaudeOpus5_6,
      long maxTokens = 16000
  )
  {
      // Format the details to extract to be placed within the prompt's context
      var detailsToExtractStr = string.Join("\n", detailsToExtract);

      // Iterate over chunks and summarize each one
      List<string> chunkSummaries = [];
      foreach (var chunk in ChunkText(text))
      {
          chunkSummaries.Add(await SummarizeDocument(chunk, detailsToExtract, model, maxTokens));
      }

      var finalSummaryPrompt = $"""

              You are looking at the chunked summaries of multiple documents that are all related.
              Combine the following summaries of the document from different truthful sources into a coherent overall summary:

              <chunked_summaries>
              {string.Concat(chunkSummaries)}
              </chunked_summaries>

              Focus on these key aspects:
              {detailsToExtractStr}

              Provide the summary in bullet points nested within the XML header for each section. For example:

              <parties involved>
              - Sublessor: [Name]
              // Add more details as needed
              </parties involved>

              If any information is not explicitly stated in the document, note it as "Not specified". Do not preamble.
          """;

      var response = await client.Messages.Create(
          new()
          {
              Model = model,
              MaxTokens = maxTokens,
              System = "You are a legal expert that summarizes notes on one document.",
              Messages = [new UserMessageParam { Content = finalSummaryPrompt }],
          }
      );

      foreach (var block in response.Content)
      {
          if (block.TryPickText(out var textBlock))
          {
              return textBlock.Text;
          }
      }
      throw new InvalidOperationException("Expected a text block in the response.");
  }

  var longSummary = await SummarizeLongDocument(documentText, detailsToExtract);
  Console.WriteLine(longSummary);
  ```

  ```go Go
  // chunkText splits the text into consecutive chunks of at most chunkSize runes.
  func chunkText(text string, chunkSize int) []string {
  	var chunks []string
  	for chunk := range slices.Chunk([]rune(text), chunkSize) {
  		chunks = append(chunks, string(chunk))
  	}
  	return chunks
  }

  func summarizeLongDocument(text string, detailsToExtract []string, model anthropic.Model, maxTokens int64) string {
  	// Format the details to extract to be placed within the prompt's context
  	detailsToExtractStr := strings.Join(detailsToExtract, "\n")

  	// Iterate over chunks and summarize each one
  	var chunkSummaries []string
  	for _, chunk := range chunkText(text, 20000) {
  		chunkSummaries = append(chunkSummaries, summarizeDocument(chunk, detailsToExtract, model, maxTokens))
  	}

  	finalSummaryPrompt := fmt.Sprintf(`

      You are looking at the chunked summaries of multiple documents that are all related.
      Combine the following summaries of the document from different truthful sources into a coherent overall summary:

      <chunked_summaries>
      %s
      </chunked_summaries>

      Focus on these key aspects:
      %s

      Provide the summary in bullet points nested within the XML header for each section. For example:

      <parties involved>
      - Sublessor: [Name]
      // Add more details as needed
      </parties involved>

      If any information is not explicitly stated in the document, note it as "Not specified". Do not preamble.
      `, strings.Join(chunkSummaries, ""), detailsToExtractStr)

  	response, err := client.Messages.New(context.Background(), anthropic.MessageNewParams{
  		Model:     model,
  		MaxTokens: maxTokens,
  		System: []anthropic.TextBlockParam{
  			{Text: "You are a legal expert that summarizes notes on one document."},
  		},
  		Messages: []anthropic.MessageParam{
  			anthropic.NewUserMessage(anthropic.NewTextBlock(finalSummaryPrompt)),
  		},
  	})
  	if err != nil {
  		log.Fatal(err)
  	}

  	for _, block := range response.Content {
  		if textBlock, ok := block.AsAny().(anthropic.TextBlock); ok {
  			return textBlock.Text
  		}
  	}
  	panic("expected a text block in the response")
  }

  // printLongSummary summarizes the sublease agreement chunk by chunk and prints the combined summary.
  func printLongSummary() {
  	longSummary := summarizeLongDocument(documentText, detailsToExtract, anthropic.ModelClaudeOpus5_6, 16000)
  	fmt.Println(longSummary)
  }
  ```

  ```java Java
  // Split the text into consecutive chunks of at most chunkSize characters
  List<String> chunkText(String text, int chunkSize) {
      return IntStream.iterate(0, start -> start < text.length(), start -> start + chunkSize)
          .mapToObj(start -> text.substring(start, Math.min(start + chunkSize, text.length())))
          .toList();
  }

  String summarizeLongDocument(String text, List<String> detailsToExtract, Model model, long maxTokens) {
      // Format the details to extract to be placed within the prompt's context
      String detailsToExtractStr = String.join("\n", detailsToExtract);

      // Iterate over chunks and summarize each one
      String chunkSummaries = chunkText(text, 20000).stream()
          .map(chunk -> summarizeDocument(chunk, detailsToExtract, model, maxTokens))
          .collect(Collectors.joining());

      String finalSummaryPrompt = """

              You are looking at the chunked summaries of multiple documents that are all related.
              Combine the following summaries of the document from different truthful sources into a coherent overall summary:

              <chunked_summaries>
              %s
              </chunked_summaries>

              Focus on these key aspects:
              %s

              Provide the summary in bullet points nested within the XML header for each section. For example:

              <parties involved>
              - Sublessor: [Name]
              // Add more details as needed
              </parties involved>

              If any information is not explicitly stated in the document, note it as "Not specified". Do not preamble.
          """
          .formatted(chunkSummaries, detailsToExtractStr);

      Message response = client.messages().create(MessageCreateParams.builder()
          .model(model)
          .maxTokens(maxTokens)
          .system("You are a legal expert that summarizes notes on one document.")
          .addUserMessage(finalSummaryPrompt)
          .build());

      return response.content().stream()
          .flatMap(block -> block.text().stream())
          .findFirst()
          .orElseThrow()
          .text();
  }

  void printLongSummary() {
      String longSummary = summarizeLongDocument(
          documentText, detailsToExtract, Model.CLAUDE_OPUS_5_6, 16000);
      IO.println(longSummary);
  }
  ```

  ```php PHP
  // Split the text into consecutive chunks of at most $chunkSize characters
  $chunkText = fn (string $text, int $chunkSize = 20000): array => mb_str_split($text, $chunkSize);

  $summarizeLongDocument = function (
      string $text,
      array $detailsToExtract,
      Model $model = Model::CLAUDE_OPUS_5_6,
      int $maxTokens = 16000,
  ) use ($client, $chunkText, $summarizeDocument): string {
      // Format the details to extract to be placed within the prompt's context
      $detailsToExtractStr = implode("\n", $detailsToExtract);

      // Iterate over chunks and summarize each one
      $chunkSummaries = array_map(
          fn (string $chunk) => $summarizeDocument($chunk, $detailsToExtract, $model, $maxTokens),
          $chunkText($text),
      );
      $chunkSummariesStr = implode('', $chunkSummaries);

      $finalSummaryPrompt = <<<PROMPT

              You are looking at the chunked summaries of multiple documents that are all related.
              Combine the following summaries of the document from different truthful sources into a coherent overall summary:

              <chunked_summaries>
              {$chunkSummariesStr}
              </chunked_summaries>

              Focus on these key aspects:
              {$detailsToExtractStr}

              Provide the summary in bullet points nested within the XML header for each section. For example:

              <parties involved>
              - Sublessor: [Name]
              // Add more details as needed
              </parties involved>

              If any information is not explicitly stated in the document, note it as "Not specified". Do not preamble.
          PROMPT;

      $response = $client->messages->create(
          model: $model,
          maxTokens: $maxTokens,
          system: 'You are a legal expert that summarizes notes on one document.',
          messages: [['role' => 'user', 'content' => $finalSummaryPrompt]],
      );

      $textBlock = array_find($response->content, fn ($block) => $block instanceof \Anthropic\Messages\TextBlock)
          ?? throw new \RuntimeException('Expected a text block in the response.');

      return $textBlock->text;
  };

  $longSummary = $summarizeLongDocument($documentText, $detailsToExtract);
  echo $longSummary . "\n";
  ```

  ```ruby Ruby
  # Split the text into consecutive chunks of at most chunk_size characters
  def chunk_text(text, chunk_size: 20_000)
    text.chars.each_slice(chunk_size).map(&:join)
  end

  def summarize_long_document(text, details_to_extract, model: Anthropic::Model::CLAUDE_OPUS_5_6, max_tokens: 16_000)
    # Format the details to extract to be placed within the prompt's context
    details_to_extract_str = details_to_extract.join("\n")

    # Iterate over chunks and summarize each one
    chunk_summaries = chunk_text(text).map do |chunk|
      summarize_document(chunk, details_to_extract, model:, max_tokens:)
    end

    final_summary_prompt = <<~PROMPT

          You are looking at the chunked summaries of multiple documents that are all related.
          Combine the following summaries of the document from different truthful sources into a coherent overall summary:

          <chunked_summaries>
          #{chunk_summaries.join}
          </chunked_summaries>

          Focus on these key aspects:
          #{details_to_extract_str}

          Provide the summary in bullet points nested within the XML header for each section. For example:

          <parties involved>
          - Sublessor: [Name]
          // Add more details as needed
          </parties involved>

          If any information is not explicitly stated in the document, note it as "Not specified". Do not preamble.
    PROMPT

    response = CLIENT.messages.create(
      model:,
      max_tokens:,
      system_: "You are a legal expert that summarizes notes on one document.",
      messages: [{role: :user, content: final_summary_prompt}]
    )

    response.content.find { |block| block.is_a?(Anthropic::Models::TextBlock) }.text
  end

  long_summary = summarize_long_document(document_text, details_to_extract)
  puts long_summary
  ```

  ```rust Rust
  // Split the text into consecutive chunks of at most chunk_size characters
  fn chunk_text(text: &str, chunk_size: usize) -> Vec<String> {
      let chars: Vec<_> = text.chars().collect();
      chars.chunks(chunk_size).map(String::from_iter).collect()
  }

  async fn summarize_long_document(
      client: &Client,
      text: &str,
      details_to_extract: &[&str],
  ) -> anthropic::Result<String> {
      // Format the details to extract to be placed within the prompt's context
      let details_to_extract_str = details_to_extract.join("\n");

      // Iterate over chunks and summarize each one
      let mut chunk_summaries = String::new();
      for chunk in chunk_text(text, 20_000) {
          chunk_summaries += &summarize_document(client, &chunk, details_to_extract).await?;
      }

      let final_summary_prompt = format!(
          r#"You are looking at the chunked summaries of multiple documents that are all related.
  Combine the following summaries of the document from different truthful sources into a coherent overall summary:

  <chunked_summaries>
  {chunk_summaries}
  </chunked_summaries>

  Focus on these key aspects:
  {details_to_extract_str}

  Provide the summary in bullet points nested within the XML header for each section. For example:

  <parties involved>
  - Sublessor: [Name]
  // Add more details as needed
  </parties involved>

  If any information is not explicitly stated in the document, note it as "Not specified". Do not preamble."#
      );

      let question = MessageParam::user(final_summary_prompt);
      let params = MessageCreateParams::builder()
          .model(Model::ClaudeOpus5_6)
          .max_tokens(16_000)
          .messages([question])
          .system("You are a legal expert that summarizes notes on one document.")
          .build();
      Ok(client.messages().create(params).await?.text())
  }

  async fn print_long_summary(
      document_text: &str,
      details_to_extract: &[&str],
  ) -> anthropic::Result<()> {
      // Initialize the Anthropic client
      let client = Client::from_env()?;

      let long_summary = summarize_long_document(&client, document_text, details_to_extract).await?;
      println!("{long_summary}");
      Ok(())
  }
  ```
</CodeGroup>

The `summarize_long_document()` (typescript, go, java: `summarizeLongDocument()`; php: `$summarizeLongDocument()`; csharp: `SummarizeLongDocument()`) function builds upon the earlier `summarize_document()` (typescript, go, java: `summarizeDocument()`; php: `$summarizeDocument()`; csharp: `SummarizeDocument()`) function by splitting the document into smaller chunks and summarizing each chunk individually.

The code applies the `summarize_document()` (typescript, go, java: `summarizeDocument()`; php: `$summarizeDocument()`; csharp: `SummarizeDocument()`) function to each chunk of up to 20,000 characters. It then concatenates the chunk summaries and makes one more call to Claude to merge them into a final summary.
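
Fixed-size chunks can cut a clause in half. As an alternative sketch, for text that separates paragraphs with blank lines, the hypothetical `chunk_by_paragraph` function below packs whole paragraphs into each chunk and falls back to a fixed-size split only when a single paragraph exceeds the limit. The earlier `get_llm_text` function replaces every run of whitespace with a single space, so its output has no blank lines, and this function would give it a fixed-size split.

```python Python
def chunk_by_paragraph(text, chunk_size=20000):
    """Hypothetical chunker that prefers paragraph boundaries."""
    chunks, current = [], ""
    # Needs text whose paragraphs are separated by a blank line
    for paragraph in text.split("\n\n"):
        candidate = f"{current}\n\n{paragraph}" if current else paragraph
        if len(candidate) <= chunk_size:
            current = candidate
            continue

        # The paragraph does not fit, so close the current chunk
        if current:
            chunks.append(current)

        # Hard-split a paragraph that is longer than the limit on its own
        while len(paragraph) > chunk_size:
            chunks.append(paragraph[:chunk_size])
            paragraph = paragraph[chunk_size:]
        current = paragraph

    if current:
        chunks.append(current)
    return chunks


print(chunk_by_paragraph("aaaa\n\nbbbb\n\ncccc", chunk_size=10))
```

Because chunks end early at paragraph boundaries, this approach might produce slightly more chunks, and therefore more API calls, than fixed-size splitting.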

The `summarize_long_document()` (typescript, go, java: `summarizeLongDocument()`; php: `$summarizeLongDocument()`; csharp: `SummarizeLongDocument()`) function isn’t strictly necessary for the example PDF, because the entire document fits within Claude’s context window. It becomes essential when a document, or a set of related documents summarized together, exceeds the context window. Even when the text fits, meta-summarization often captures important details that a single-pass summary misses.
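
If you want to fall back to meta-summarization only when needed, a small router is one option. In this sketch, `choose_summarizer` and the token budget are hypothetical, and the estimate uses the rate of about 1 token per 2.8 characters from this guide’s sample agreement; actual token counts vary by text and model.

```python Python
import math


def estimate_tokens(text, chars_per_token=2.8):
    # Rough heuristic only, not an exact token count
    return math.ceil(len(text) / chars_per_token)


def choose_summarizer(text, single_pass, meta, input_token_budget):
    """Hypothetical router: pick the summarizer that suits the document length.

    input_token_budget should leave room for the instructions and the response.
    """
    if estimate_tokens(text) <= input_token_budget:
        return single_pass
    return meta


# Labels stand in for the two summarization functions
print(choose_summarizer("x" * 280, "single", "meta", input_token_budget=100))  # single
print(choose_summarizer("x" * 281, "single", "meta", input_token_budget=100))  # meta
```

In your pipeline, you could pass `summarize_document` and `summarize_long_document` in place of the labels and call whichever function is returned.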

### Use summary indexed documents to explore a large collection of documents

Searching a collection of documents with an LLM usually involves retrieval-augmented generation (RAG). However, a basic RAG approach might be insufficient when documents are large or precise retrieval is crucial. Summary indexing is an advanced RAG approach that ranks documents for retrieval more efficiently, using less context than traditional RAG methods. You first use Claude to generate a concise summary of each document in your corpus, and then use Claude to rank how relevant each summary is to the query. For further details, including a code-based example, see the summary indexed documents section in the [summarization recipe](https://platform.claude.com/cookbook/capabilities-summarization-guide).
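
The two steps can be sketched as follows. This is not the recipe’s implementation: the function names, the prompts, the 0 to 10 relevance scale, and the `ask_model` callable (a function that sends a prompt to Claude and returns the text reply) are assumptions, and a stub replaces the real API call.

```python Python
import re


def build_summary_index(documents, ask_model):
    """Step 1 (run once): summarize each document in the corpus."""
    return {
        doc_id: ask_model(f"Summarize this legal document concisely.\n\n{text}")
        for doc_id, text in documents.items()
    }


def rank_documents(query, index, ask_model, top_k=3):
    """Step 2 (run per query): score each summary and return the best document IDs."""
    scores = {}
    for doc_id, summary in index.items():
        reply = ask_model(
            "Rate how relevant the summary is to the query from 0 to 10. "
            f"Reply as <score>N</score>.\n\nQuery: {query}\n\nSummary: {summary}"
        )
        match = re.search(r"<score>\s*(\d+)\s*</score>", reply)
        # Assumption: treat an unparseable reply as irrelevant
        scores[doc_id] = int(match.group(1)) if match else 0
    return sorted(scores, key=scores.get, reverse=True)[:top_k]


def stub_model(prompt):
    # Stand-in for Claude: echo the text as its summary, score by keyword match
    tail = prompt.rsplit("\n\n", 1)[-1]
    if prompt.startswith("Summarize"):
        return tail
    return "<score>9</score>" if "parking" in tail else "<score>1</score>"


corpus = {"lease_a": "Rent is due monthly.", "lease_b": "Includes two parking spaces."}
index = build_summary_index(corpus, stub_model)
print(rank_documents("Which leases include parking?", index, stub_model, top_k=1))
```

Because the index is built once and reused, each query only needs to process the short summaries until you open the top-ranked documents in full.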

### Fine-tune Claude to learn from your dataset

Fine-tuning is another advanced technique for improving Claude’s summaries. It trains Claude on a custom dataset that reflects your legal summarization needs so that the model adapts to your use case. Here’s an overview of the process:

1. **Identify errors:** Collect instances where Claude’s summaries fall short, for example by missing critical legal details, misunderstanding context, or using inappropriate legal terminology.

2. **Curate a dataset:** Compile these examples into a dataset that pairs each original legal document with your corrected summary, so that Claude learns the behavior you want.

3. **Perform fine-tuning:** Continue training the model on your curated dataset to adjust its weights. This helps Claude adapt to the requirements of your legal domain and summarize documents according to your standards.

4. **Improve iteratively:** Fine-tuning is not a one-time process. As Claude generates more summaries, add new examples where it underperforms and fine-tune again. Over time, this feedback loop can produce a model that is highly specialized for your legal summarization tasks.
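
The dataset curation step might look like the following sketch, which writes each document and corrected summary pair as one JSON Lines record. The `to_jsonl` helper, the input field names, and the record layout are assumptions, so check your fine-tuning provider’s documentation for the required schema.

```python Python
import json

SYSTEM_PROMPT = (
    "You are a legal analyst specializing in real estate law, known for highly "
    "accurate and detailed summaries of sublease agreements."
)


def to_jsonl(examples):
    """Hypothetical helper: convert corrected examples to JSON Lines text."""
    lines = []
    for example in examples:
        # Assumed record layout: system prompt plus one user/assistant exchange
        record = {
            "system": SYSTEM_PROMPT,
            "messages": [
                {
                    "role": "user",
                    "content": f"Summarize this agreement:\n\n{example['document']}",
                },
                {"role": "assistant", "content": example["corrected_summary"]},
            ],
        }
        # json.dumps escapes newlines, so each record stays on one line
        lines.append(json.dumps(record, ensure_ascii=False))
    return "\n".join(lines)


# Made-up example pair
examples = [{"document": "Sample lease text", "corrected_summary": "- Term: Not specified"}]
print(to_jsonl(examples))
```

Using the same system prompt and instructions as your production calls helps keep the training data close to what the model sees at inference time.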

<Tip>
  Fine-tuning is currently only available through Amazon Bedrock. Additional details are available in the [AWS launch blog](https://aws.amazon.com/blogs/machine-learning/fine-tune-anthropics-claude-3-haiku-in-amazon-bedrock-to-boost-model-accuracy-and-quality/).
</Tip>

<CardGroup cols={2}>
  <Card title="Summarization recipe" icon="link" href="https://platform.claude.com/cookbook/capabilities-summarization-guide">
    View a fully implemented code-based example of how to use Claude to summarize contracts.
  </Card>

  <Card title="Citations recipe" icon="link" href="https://platform.claude.com/cookbook/misc-using-citations">
    Explore the Citations recipe for guidance on making generated information accurate and traceable to its source.
  </Card>
</CardGroup>